---
name: tres-asc845-swap-reprice-skill
description: >
  Reprice swap transaction legs under ASC 845 (Nonmonetary Transactions) to ensure clearing accounts
  net to zero. Use this skill whenever the user wants to: reprice swaps, fix clearing account residuals,
  apply equal-value exchange to swap legs, run setBatchUseCounterpartyFiatValue, zero out a clearing
  account, apply ASC 845, fix swap pricing mismatches, ensure no gain/loss on swaps, or close a month
  where a swaps/trade clearing account has a residual balance. Also trigger when the user mentions
  "counterparty fiat value", "swap repricing", "clearing account net to zero", or "equal value exchange".
compatibility: "Requires TRES Finance MCP connector"
---

# ASC 845 Swap Repricing Skill

## Purpose

Implements **equal-value exchange under ASC 845 (Nonmonetary Transactions)** for swap transactions
in TRES Finance. In a simultaneous swap, this skill treats the fair value of the asset surrendered
(outflow) as the best evidence of the fair value of the asset received (inflow). It reprices the
inflow legs of each swap so that their total fiat value equals the total of the outflow legs; with
both sides carrying the same value, the clearing account nets to zero.

## When to Use

- A swaps/trade clearing account has a non-zero residual after month-end
- User wants to apply ASC 845 to a population of swap transactions
- User says "setBatchUseCounterpartyFiatValue" or similar

## MCP Server

All GraphQL calls use the **`user-tres-finance`** MCP server (`execute` tool).

Variable keys and nested input fields MUST use **camelCase**, and filter suffixes after an underscore are capitalized (e.g. `timestamp_Gte`, not `timestamp_gte`).

## Prerequisites

- TRES Finance MCP connection (`user-tres-finance`)
- The user must provide:
  1. **Target ERP account**: the clearing account to zero out (e.g. "Swaps Clearing Account", NS #818)
  2. **Transaction scope**: either a date range (`timestamp_Gte` / `timestamp_Lte`) or specific transaction hashes
  3. **Confirmation**: explicit approval before any mutation is executed

## Workflow

### Step 1: Gather Parameters

Ask the user for:
- Target ERP account name or ID (the clearing account)
- Date range OR list of transaction hashes
- **Activity tags** (optional): restrict the scope to transactions with specific classification
  activities (e.g. "STAKING LOCKUP", "SWAP"). The user may select none, one, or many; if none are
  selected, all activities are included. Use `tx_Classification_Activity_In` on the TRES query.
- Currency (default: USD)
- Whether to run in **dry-run** (preview only) or **execute** mode

### Step 2: Query Subtransactions

Use the TRES `subTransaction` query to fetch all subtransactions in scope. Request these fields for each subtransaction (this is the selection set only, not the full query):
```graphql
{
  id
  amount
  balanceFactor
  timestamp
  fiatValue
  isManualFiatValue
  belongsTo { id name }
  asset { assetClass { symbol } }
  tx { id identifier classification { activity } }
  flowRule {
    ruleName
    integrationAccount { name value }
  }
}
```

If the user specified activity tags, pass them on the query, e.g.
`tx_Classification_Activity_In: ["STAKING LOCKUP", "SWAP"]`. This filter excludes transactions with
`classification: null`, so apply it only when the user explicitly requests it.
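A minimal sketch of building the filter arguments for a date-range scope, so the activity filter is present only when requested. The helper `build_filters` is hypothetical, and the ISO 8601 timestamp format is an assumption; the filter keys are the ones named in this skill.

```python
def build_filters(start, end, activity_tags=None):
    """Hypothetical helper: filter arguments for the subTransaction query."""
    filters = {"timestamp_Gte": start, "timestamp_Lte": end}
    # Omit the key entirely when no tags were chosen, so that
    # transactions with `classification: null` stay in scope.
    if activity_tags:
        filters["tx_Classification_Activity_In"] = list(activity_tags)
    return filters


# Assumption: timestamps are passed as ISO 8601 strings.
print(build_filters("2025-01-01T00:00:00Z", "2025-01-31T23:59:59Z"))
print(build_filters("2025-01-01T00:00:00Z", "2025-01-31T23:59:59Z", ["SWAP"]))
```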

Paginate in batches of 50 to avoid timeouts, then save the combined results to a single JSON file as input for the orchestrator script.
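The pagination loop could look roughly like this sketch. `fetch_page` is a hypothetical callable wrapping the MCP `execute` tool; it pages with `limit` and `offset`, as the queries in the other TRES skills do.

```python
PAGE_SIZE = 50  # batch size used to avoid timeouts


def fetch_all(fetch_page, page_size=PAGE_SIZE):
    """Collect every page. `fetch_page(limit, offset)` is hypothetical."""
    rows, offset = [], 0
    while True:
        page = fetch_page(limit=page_size, offset=offset)
        rows.extend(page)
        # A short (or empty) page means there is nothing left to fetch.
        if len(page) < page_size:
            return rows
        offset += page_size
```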

### Step 3: Run the Orchestrator Script

From the skill's `scripts/` directory, run `orchestrate_reprice.py`. It parses MCP response shapes, applies the account filter, prints the preview, and generates the mutation JSON:

```bash
cd "${CLAUDE_PLUGIN_ROOT}/skills/tres-asc845-swap-reprice-skill/scripts" && \
python3 orchestrate_reprice.py \
  --input /path/to/swap_reprice_input.json \
  --account-name "Swaps Clearing Account" \
  --output /path/to/reprice_plan.json \
  --mutations-output /path/to/reprice_mutations.json
```

Use `--account-value` instead of `--account-name` when filtering by ERP account number. Pass `--activity-tags SWAP "STAKING LOCKUP"` when the user requested activity filters.
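As a sketch of how these flags combine, the hypothetical helper below assembles the argument list. The flags come from this skill; treating `--account-name` and `--account-value` as mutually exclusive is an assumption based on "instead of".

```python
def build_command(input_path, plan_path, mutations_path,
                  account_name=None, account_value=None, activity_tags=()):
    """Hypothetical helper: argv list for orchestrate_reprice.py."""
    # Assumption: exactly one account selector is passed.
    if (account_name is None) == (account_value is None):
        raise ValueError("pass exactly one of account_name or account_value")

    cmd = ["python3", "orchestrate_reprice.py", "--input", input_path]
    if account_name is not None:
        cmd += ["--account-name", account_name]
    else:
        cmd += ["--account-value", str(account_value)]
    cmd += ["--output", plan_path, "--mutations-output", mutations_path]
    if activity_tags:
        # Each tag is its own argument, so "STAKING LOCKUP" needs no quoting.
        cmd += ["--activity-tags", *activity_tags]
    return cmd
```

Passing the list to `subprocess.run(cmd, cwd=scripts_dir, check=True)` (with `scripts_dir` set to the skill's `scripts/` path) avoids shell quoting problems with names that contain spaces.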

The script prints a preview to stdout and writes:
- `reprice_plan.json`: full plan with per-transaction adjustments
- `reprice_mutations.json`: ready-to-execute `setManualFiatValue` variables

For lower-level repricing only (no orchestration), use `reprice_swaps.py` directly; see `scripts/reprice_swaps.py` for flags.

### Step 4: Repricing Logic (ASC 845)

The orchestrator implements the logic below. Read `scripts/reprice_swaps.py` for the canonical implementation.

The core principle: calculate the **difference** between total outflow fiat and total inflow fiat,
then distribute that difference across inflows **in proportion to their token amounts**. This keeps
the original pricing as the base and changes the inflow total by exactly the amount needed to match
the outflow total.
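Written as a formula, ignoring rounding (the symbols are introduced here for illustration: `O_j` is an outflow fiat value, `F_i` and `a_i` are an inflow's fiat value and token amount, and `F'_i` is its new fiat value):

$$
D = \sum_j O_j - \sum_i F_i, \qquad F'_i = F_i + D \cdot \frac{a_i}{\sum_k a_k}
$$

$$
\sum_i F'_i = \sum_i F_i + D \cdot \frac{\sum_i a_i}{\sum_k a_k} = \sum_i F_i + D = \sum_j O_j
$$

The proportions sum to 1, so the repriced inflows total the outflows. With a single inflow the proportion is 1 and the new value is simply the outflow total.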

For each parent transaction:

**Case 1: One outflow, one inflow**
```python
inflow.newFiatValue = outflow.fiatValue
```

**Case 2: One outflow, many inflows**
```python
difference = outflow.fiatValue - sum(i.fiatValue for i in inflows)
totalInflowTokens = sum(i.amount for i in inflows)
for inflow in inflows:
    # Each inflow absorbs its token-weighted share of the difference
    tokenProportion = inflow.amount / totalInflowTokens
    inflow.newFiatValue = inflow.fiatValue + (difference * tokenProportion)
```

**Case 3: Many outflows, one inflow**
```python
inflow.newFiatValue = sum(o.fiatValue for o in outflows)
```

**Case 4: Many outflows, many inflows**
```python
totalOutflowFiat = sum(o.fiatValue for o in outflows)
totalInflowFiat = sum(i.fiatValue for i in inflows)
difference = totalOutflowFiat - totalInflowFiat
totalInflowTokens = sum(i.amount for i in inflows)
for inflow in inflows:
    # Same allocation as Case 2, measured against the combined outflow total
    tokenProportion = inflow.amount / totalInflowTokens
    inflow.newFiatValue = inflow.fiatValue + (difference * tokenProportion)
```
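
All four cases assume the subtransactions are already grouped by parent transaction and split into outflows and inflows. A minimal sketch of that step, assuming a negative `balanceFactor` marks an outflow, a positive one marks an inflow, and only legs mapped to the target account are kept (`group_swap_legs` is hypothetical; the scripts may filter differently):

```python
from collections import defaultdict


def group_swap_legs(subtxs, account_name):
    """Hypothetical helper: {tx id: {"outflows": [...], "inflows": [...]}}."""
    groups = defaultdict(lambda: {"outflows": [], "inflows": []})
    for subtx in subtxs:
        # Guard against a null flowRule or integrationAccount.
        account = (subtx.get("flowRule") or {}).get("integrationAccount") or {}
        if account.get("name") != account_name:
            continue  # assumption: legs on other accounts are ignored

        # Assumption: the sign of balanceFactor gives the direction.
        factor = float(subtx["balanceFactor"])
        if factor == 0:
            continue
        side = "outflows" if factor < 0 else "inflows"
        groups[subtx["tx"]["id"]][side].append(subtx)
    return dict(groups)
```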

**Worked example (Case 2):**
```
Before:  Outflow = 100 tokens @ $100 | Inflows = 25 tokens @ $25, 25 @ $25, 35 @ $35 (total $85)
         Difference = $100 - $85 = $15 | Total inflow tokens = 85

After:   Inflow 1: $25 + ($15 × 25/85) = $25 + $4.41 = $29.41
         Inflow 2: $25 + ($15 × 25/85) = $25 + $4.41 = $29.41
         Inflow 3: $35 + ($15 × 35/85) = $35 + $6.18 = $41.18
         Total inflows after = $100.00 ✓  (clearing account nets to zero)
```

**Edge cases:**
- If `totalInflowTokens == 0`, token proportions are undefined, so distribute the difference equally across inflows
- If a subtransaction already has `isManualFiatValue == true`, it was manually repriced before; flag it for user review
- Skip transactions with only outflows or only inflows (not a complete swap)
- Assign the last inflow in the group the remainder (outflow total minus the other repriced inflows) so rounding is absorbed and the totals match exactly
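
The cases and edge cases above can be combined into one function. This is a sketch, not the code in `reprice_swaps.py`: `reprice_inflows` is hypothetical, and it assumes non-null, non-negative `fiatValue` and `amount` values and rounding to cents with half-up.

```python
from decimal import ROUND_HALF_UP, Decimal

CENT = Decimal("0.01")  # assumption: values are rounded to cents


def dec(value):
    # Convert via str so float inputs keep their printed digits.
    return Decimal(str(value))


def reprice_inflows(outflows, inflows):
    """Hypothetical helper: return ({id: new value}, [ids flagged as manual])."""
    if not outflows or not inflows:
        return {}, []  # not a complete swap

    target = sum(dec(o["fiatValue"]) for o in outflows)
    difference = target - sum(dec(i["fiatValue"]) for i in inflows)
    total_tokens = sum(dec(i["amount"]) for i in inflows)

    new_values, allocated = {}, Decimal(0)
    for leg in inflows[:-1]:
        if total_tokens == 0:
            share = Decimal(1) / len(inflows)  # equal split fallback
        else:
            share = dec(leg["amount"]) / total_tokens
        value = dec(leg["fiatValue"]) + difference * share
        value = value.quantize(CENT, rounding=ROUND_HALF_UP)
        new_values[leg["id"]] = value
        allocated += value

    # The last inflow takes the remainder, so the totals match exactly.
    new_values[inflows[-1]["id"]] = target - allocated
    flagged = [i["id"] for i in inflows if i.get("isManualFiatValue")]
    return new_values, flagged


# The Case 2 worked example.
outs = [{"id": "o1", "amount": 100, "fiatValue": 100}]
ins = [
    {"id": "i1", "amount": 25, "fiatValue": 25},
    {"id": "i2", "amount": 25, "fiatValue": 25},
    {"id": "i3", "amount": 35, "fiatValue": 35},
]
values, flagged = reprice_inflows(outs, ins)
print([str(v) for v in values.values()])  # ['29.41', '29.41', '41.18']
```

Because the weights are raw token amounts, an inflow with a large token count absorbs most of the difference even when the inflows are different assets with very different unit prices; such transactions deserve a closer look in the preview.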

### Step 5: Preview the Reprice Plan

Present the orchestrator's stdout summary and/or the plan JSON to the user, one row per transaction, for example:

```
TX Identifier | Outflow Total | Inflow Before | Inflow After | Adjustment
------------- | ------------- | ------------- | ------------ | ----------
0xabc...      | $1,234.56     | $1,230.00     | $1,234.56    | +$4.56
0xdef...      | $5,678.90     | $5,670.00     | $5,678.90    | +$8.90
```

Also show aggregate stats:
- Total transactions affected
- Total outflow fiat
- Total inflow fiat (before)
- Total inflow fiat (after)
- Net clearing account residual, before and after (the "after" value should be $0)
- Number of subtransactions with an existing manual fiat value that will be overwritten
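
These stats can be derived from the per-transaction rows. In this sketch, `summarize` and the row keys are hypothetical and do not describe the actual layout of `reprice_plan.json`; the sample values are the two rows from the preview table.

```python
from decimal import Decimal


def summarize(rows):
    """Hypothetical helper: aggregate stats for the preview."""
    def total(key):
        return sum((Decimal(row[key]) for row in rows), Decimal(0))

    outflow, before, after = total("outflow"), total("before"), total("after")
    return {
        "transactions": len(rows),
        "outflow_total": outflow,
        "inflow_before": before,
        "inflow_after": after,
        # Residual is outflow minus inflow, matching the repricing difference.
        "residual_before": outflow - before,
        "residual_after": outflow - after,
        "manual_overwrites": sum(row["manual"] for row in rows),
    }


# Assumed row shape; "manual" counts inflows that were already manually priced.
stats = summarize([
    {"outflow": "1234.56", "before": "1230.00", "after": "1234.56", "manual": 0},
    {"outflow": "5678.90", "before": "5670.00", "after": "5678.90", "manual": 1},
])
print(stats["residual_before"], stats["residual_after"])  # 13.46 0.00
```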

### Step 6: Execute (with user confirmation)

**Never run mutations without explicit user confirmation.**

Only after the user confirms, execute `setManualFiatValue` for each inflow subtransaction (use variables from `reprice_mutations.json`):

```graphql
mutation SetManualFiatValue($id: ID!, $newFiatValue: String!, $currency: String) {
  setManualFiatValue(id: $id, newFiatValue: $newFiatValue, currency: $currency) {
    subTransaction {
      id
      fiatValue
      isManualFiatValue
    }
  }
}
```

Execute the mutations one at a time (not as a batch) so that a locked-period error affects only that
subtransaction and the rest can proceed. If the user prefers `setBatchManualFiatValue` for speed,
group inflows by asset and batch only groups that share a uniform per-unit price.
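
A minimal sketch of the one-at-a-time loop. `execute` is a hypothetical callable that sends `SetManualFiatValue` through the MCP `execute` tool; it is assumed to return a standard GraphQL response whose failures appear in an `errors` list.

```python
def apply_mutations(mutations, execute, confirmed):
    """Hypothetical helper: return (applied ids, [(id, error message)])."""
    if not confirmed:
        raise RuntimeError("user confirmation is required before mutating")

    applied, failed = [], []
    for variables in mutations:
        response = execute(variables)  # one subtransaction per call
        errors = response.get("errors")  # assumption: GraphQL-style errors
        if errors:
            # Record the failure (e.g. a locked period) and keep going.
            failed.append((variables["id"], errors[0]["message"]))
        else:
            applied.append(variables["id"])
    return applied, failed
```

Reporting the `failed` list back to the user shows exactly which subtransactions still need attention.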

**Important**: `setManualFiatValue` takes `newFiatValue` as a string.
`setBatchManualFiatValue` takes `ids` (list) and `newUnitValue` (Float) and sets each value to
`newUnitValue * amount`, so use it only when every subtransaction in the batch should have the same unit price.
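
The sketch below shows both rules: formatting `newFiatValue` as a string, and checking whether a group of legs can share one `newUnitValue`. Both helpers are hypothetical, and requiring exactly equal unit prices (no tolerance) is an assumption.

```python
from decimal import Decimal
from fractions import Fraction


def single_variables(subtx_id, new_value, currency="USD"):
    """Hypothetical helper: variables for setManualFiatValue."""
    # Fixed-point formatting avoids scientific notation such as "1E+2".
    return {"id": subtx_id,
            "newFiatValue": format(Decimal(new_value), "f"),
            "currency": currency}


def uniform_unit_value(legs):
    """Hypothetical helper: shared unit price, or None if batching is unsafe."""
    units = set()
    for new_value, amount in legs:  # (new fiat value, token amount) as strings
        if Fraction(amount) == 0:
            return None  # no unit price can be derived
        units.add(Fraction(new_value) / Fraction(amount))  # exact ratio
    return float(units.pop()) if len(units) == 1 else None


print(uniform_unit_value([("29.41", "25"), ("29.41", "25")]))  # 1.1764
print(uniform_unit_value([("29.41", "25"), ("41.18", "35")]))  # None
```

The second call uses values from the Case 2 worked example: after rounding, the legs no longer share a unit price, so a batch call could reintroduce a small residual.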

### Step 7: Verify

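Re-run the Step 2 query and re-aggregate outflow and inflow fiat values to confirm the clearing account now nets to zero. Transactions that were skipped, or whose mutations failed, can still leave a residual; report those to the user.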
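
Aggregating per transaction makes any leftover residual traceable. This sketch uses a hypothetical `find_residuals` helper and assumes the rows are already filtered to the clearing account, `fiatValue` is non-negative, and a negative `balanceFactor` marks an outflow.

```python
from collections import defaultdict
from decimal import Decimal


def find_residuals(subtxs):
    """Hypothetical helper: {tx identifier: outflow - inflow} where non-zero."""
    residuals = defaultdict(Decimal)
    for subtx in subtxs:
        value = Decimal(str(subtx["fiatValue"] or 0))  # null counts as 0
        # Assumption: negative balanceFactor = outflow, otherwise inflow.
        is_outflow = float(subtx["balanceFactor"]) < 0
        residuals[subtx["tx"]["identifier"]] += value if is_outflow else -value
    return {tx: r for tx, r in residuals.items() if r != 0}
```

An empty result means every transaction nets to zero individually, which is a stronger check than the account total alone, where offsetting residuals could cancel out.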

## Error Handling

- **Locked period**: If a subtransaction is in a locked period, warn the user. They must unlock the
  period via `deleteLockedPeriod`, apply the changes, then re-lock it via `createLockedPeriod`.
- **Missing fiat values**: If an outflow's `fiatValue` is null, skip the transaction and flag it.
- **Zero-value legs**: If the outflow total is $0, skip the transaction (there is no value to propagate).
- **Already manual**: Flag the subtransaction and overwrite it, but only after the user has confirmed the batch.
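
Apart from locked periods, these checks need only the queried fields, so they can run before any mutation. A rough sketch with a hypothetical `triage` helper; the action labels, messages, and check order are assumptions.

```python
from decimal import Decimal


def triage(outflows, inflows):
    """Hypothetical helper: return (action, reason) for one transaction."""
    if not outflows or not inflows:
        return "skip", "not a complete swap"
    # Check for nulls first, since they would break the sum below.
    if any(o["fiatValue"] is None for o in outflows):
        return "skip_and_flag", "outflow fiatValue is null"
    if sum(Decimal(str(o["fiatValue"])) for o in outflows) == 0:
        return "skip", "outflow total is zero"
    if any(i.get("isManualFiatValue") for i in inflows):
        # Still repriced, but surfaced so the user confirms the overwrite.
        return "reprice_and_flag", "inflow already manually priced"
    return "reprice", ""
```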

## Script Reference

| Script | Role |
|--------|------|
| `scripts/orchestrate_reprice.py` | Primary entry point: parses MCP JSON, filters, previews, and writes the plan and mutations |
| `scripts/reprice_swaps.py` | Core ASC 845 repricing engine (imported by orchestrator; usable standalone) |
