---
name: tres-asset-balance-validation
description: >
  Validate wallet balances in TRES Finance against DeBank and generate a discrepancy
  report. Use this skill whenever the user asks to validate, verify, cross-check, or
  audit their TRES balances against on-chain data or DeBank. Also trigger when the
  user asks if their balances are correct or wants to see discrepancies. Only
  EVM-compatible wallets are supported.
---

# TRES Finance Asset Balance Validation

## Overview

This skill validates wallet balances in **TRES Finance** against **DeBank** and produces a discrepancy report as both an interactive HTML file and a PDF. For each EVM wallet, it compares per-asset token amounts (including the tokens underlying DeFi positions) and flags matches, minor differences, major discrepancies, missing assets, untracked tokens, and unmatched positions.

> **Scope:** Only EVM-compatible wallets are supported (DeBank limitation). Exchange accounts, non-EVM chains, and empty wallets are skipped.

---

## When to Use

Trigger this skill whenever a user asks to:

- Validate or verify their TRES balances
- Cross-check or audit wallets against external on-chain data
- Compare TRES data to DeBank
- Check if their balances are correct

**Example phrases:**
- *"Validate my balances"*
- *"Check my wallets against DeBank"*
- *"Are my TRES balances correct?"*
- *"Show me any discrepancies between TRES and on-chain data"*

---

## Prerequisites

| Requirement | Details |
|---|---|
| TRES Finance access | Must be authenticated via `get_viewer` |
| DeBank API key | Free key available at [cloud.debank.com](https://cloud.debank.com) |
| EVM wallets | At least one `0x...` wallet tracked in TRES |

---

## Process Overview

### Step 1 — Authenticate with TRES
Call `get_viewer` to confirm the organization name.

### Step 2 — Fetch wallets and balances from TRES

**IMPORTANT (timeout handling):** For large orgs, the `internalAccount` query times out when it requests both `balances` and `positions`. Split the work into two queries: fetch wallets and balances here, then fetch positions in Step 3.

**Query 1: Wallets + Balances only (no positions)**

```graphql
query {
  internalAccount {
    results {
      id
      name
      identifier
      isExchange
      platforms
      balances {
        amount
        asset {
          symbol
          contract { identifier }
        }
        fiatValue { value unitPrice fiatCurrency }
      }
    }
  }
}
```

> **Note:** The `amount` field is returned as a **string**, not a number. Always `float()` it before arithmetic.

**Wallet classification:**

| Type | Condition | Validated? |
|---|---|---|
| EVM | `0x...` address + EVM platform + `isExchange: false` | ✅ Yes |
| Exchange | `isExchange: true` | ❌ No |
| Non-EVM | Bitcoin, Tezos, Tron, etc. | ❌ No |
| Empty | No asset balances | ❌ No |

**Supported EVM platforms:** Ethereum, Arbitrum, Optimism, Polygon, Base, Avalanche, Binance, Gnosis Chain, zkSync, Fantom, Celo, Berachain, Linea, Scroll, Sonic, HyperEVM.
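
A minimal sketch of the classification rules, run against one `internalAccount` result. The name `classify_wallet` and its return labels are hypothetical. It assumes `platforms` is a list of enum strings, lists only a subset of the supported platforms, and treats a wallet with no asset balances as empty.

```python
import re

# Assumption: enum spellings; only a subset of the supported platforms is listed
EVM_PLATFORMS = {"ETHEREUM", "ARBITRUM", "OPTIMISM", "POLYGON", "BASE"}
EVM_ADDRESS = re.compile(r"0x[0-9a-fA-F]{40}")


def classify_wallet(wallet):
    """Hypothetical helper: return 'exchange', 'non-evm', 'empty', or 'evm'."""
    if wallet["isExchange"]:
        return "exchange"
    has_evm_address = EVM_ADDRESS.fullmatch(wallet["identifier"]) is not None
    has_evm_platform = any(p in EVM_PLATFORMS for p in wallet["platforms"])
    if not (has_evm_address and has_evm_platform):
        return "non-evm"
    # Empty: no asset balances
    if not wallet["balances"]:
        return "empty"
    return "evm"
```

Only `evm` wallets continue to validation. The other three labels can serve as the reason shown under "Skipped wallets".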

### Step 3 — Fetch DeFi positions from TRES

**Do NOT use the `positions` sub-field on `internalAccount`.** It returns all historical snapshots (potentially 3000+ entries per wallet) and will time out or exceed token limits.

Instead, use the dedicated `getStatelessWalletsPositions` query which returns **current** positions only:

```graphql
query {
  getStatelessWalletsPositions(
    walletIdentifiers: ["0x..."],
    platform: ETHEREUM,
    application: "aave-v3"
  ) {
    walletIdentifier
    displayName
    positionType
    platform
    children {
      symbol
      amount
      assetIdentifier
      fiatValue
    }
    fiatValue
    id
  }
}
```

**Required parameters:**
- `walletIdentifiers`: array of wallet addresses
- `platform`: must be an enum value like `ETHEREUM`, `POLYGON`, `ARBITRUM`, etc.

**Optional but recommended:**
- `application`: filter by protocol (e.g. `"aave-v3"`, `"verse"`, `"lido"`, `"merkl"`, `"uniswap-v4"`, `"sablier"`, `"ethena"`, `"stakewise"`, `"quickswap"`, `"steer"`, `"yieldnest"`, `"morphoblue"`)

**IMPORTANT:** Without the `application` filter, the query returns empty results. Always specify the application.

**Batching strategy:**
1. First, fetch DeBank `all_complex_protocol_list` for each wallet to discover which protocols have positions
2. Map DeBank protocol names to TRES application names (lowercase, hyphenated)
3. Use GraphQL aliases to batch multiple wallet+platform+application combos into a single query:

```graphql
query {
  a1: getStatelessWalletsPositions(walletIdentifiers: ["0x..."], platform: ETHEREUM, application: "aave-v3") {
    walletIdentifier displayName positionType platform id
    children { symbol amount assetIdentifier fiatValue }
  }
  a2: getStatelessWalletsPositions(walletIdentifiers: ["0x..."], platform: ETHEREUM, application: "verse") {
    walletIdentifier displayName positionType platform id
    children { symbol amount assetIdentifier fiatValue }
  }
}
```

Keep each batched query to ~6 aliases max to avoid timeouts.
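
One way to build the batches, as a sketch. `to_application` and `build_batches` are hypothetical. The selected fields come from the aliased query in this step.

```python
import json

FIELDS = ("walletIdentifier displayName positionType platform id "
          "children { symbol amount assetIdentifier fiatValue }")


def to_application(debank_name):
    """Hypothetical helper: map a DeBank protocol name to a TRES application."""
    return "-".join(debank_name.lower().split())


def build_batches(combos, size=6):
    """Hypothetical helper: one query per `size` (wallet, platform, app) tuples."""
    queries = []
    for start in range(0, len(combos), size):
        parts = []
        for i, (wallet, platform, app) in enumerate(combos[start:start + size], 1):
            # Strings are quoted with json.dumps; the platform enum stays unquoted
            parts.append(
                f"a{i}: getStatelessWalletsPositions("
                f"walletIdentifiers: [{json.dumps(wallet)}], "
                f"platform: {platform}, application: {json.dumps(app)}) "
                f"{{ {FIELDS} }}"
            )
        queries.append("query {\n  " + "\n  ".join(parts) + "\n}")
    return queries
```

Aliases restart at `a1` in each query because they only need to be unique within a single request.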

### Step 4 — Retrieve DeBank API key

Read `DEBANK_API_KEY` from plugin user config — do **not** ask the user to paste it in chat.
If the key is absent or empty, stop and display:

> "DEBANK_API_KEY is not configured. Please add it via the plugin settings (obtain your key at https://cloud.debank.com)."

### Step 5 — Fetch DeBank data via bash

For each EVM wallet, fetch **two** endpoints:

1. **Token balances:** `all_token_list` — covers all chains without requiring a `chain_id`
2. **DeFi protocol positions:** `all_complex_protocol_list` — returns LP, staking, lending positions with underlying token amounts

Use `--data-urlencode` with `-G` so that curl URL-encodes the wallet address and appends it as a query parameter, rather than having the shell interpolate it into the URL string:

```bash
# Token balances
curl -s -G \
  -H "AccessKey: ${user_config.DEBANK_API_KEY}" \
  --data-urlencode "id=$WALLET_ADDR" \
  "https://pro-openapi.debank.com/v1/user/all_token_list"

# DeFi positions
curl -s -G \
  -H "AccessKey: ${user_config.DEBANK_API_KEY}" \
  --data-urlencode "id=$WALLET_ADDR" \
  "https://pro-openapi.debank.com/v1/user/all_complex_protocol_list"
```

**Price filter:** Discard any token whose `price` is null or below `0.01`. These tokens are excluded from all matching, display, and reporting.

**Rate limiting:** Add a 0.3s delay between wallet requests to avoid 429 errors.
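
A minimal sketch of the filter and the delay together. `keep_priced`, `fetch_all`, and the `fetch_tokens` callback are hypothetical; `fetch_tokens` is assumed to wrap the `all_token_list` call and return the parsed JSON list for one wallet.

```python
import time

MIN_PRICE = 0.01


def keep_priced(tokens):
    """Hypothetical helper: drop tokens with a null, absent, or sub-cent price."""
    return [t for t in tokens if (t.get("price") or 0) >= MIN_PRICE]


def fetch_all(wallets, fetch_tokens, delay=0.3):
    """Hypothetical helper: fetch wallets one at a time, pausing between them."""
    results = {}
    for i, wallet in enumerate(wallets):
        if i > 0:
            time.sleep(delay)  # no pause is needed before the first request
        # Assumption: fetch_tokens(wallet) returns the parsed token list
        results[wallet] = keep_priced(fetch_tokens(wallet))
    return results
```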

### Step 6 — Match regular assets

Matching must be **chain-aware**. DeBank's `all_token_list` returns a `chain` field per
token (e.g. `"eth"`, `"arb"`, `"bsc"`). TRES balances are tied to a specific platform
via the wallet's `platforms` array or the balance's context. Always prefer a per-chain
match before falling back to cross-chain aggregation.

**Chain ID mapping** (DeBank `chain` → TRES platform):

| DeBank `chain` | TRES platform |
|---|---|
| `eth` | ETHEREUM |
| `arb` | ARBITRUM |
| `op` | OPTIMISM |
| `matic` | POLYGON |
| `base` | BASE |
| `bsc` | BNB (Binance) |
| `avax` | AVALANCHE |
| `ftm` | FANTOM |
| `xdai` | GNOSIS |
| `era` | ZKSYNC |
| `celo` | CELO |
| `linea` | LINEA |
| `scrl` | SCROLL |
| `mnt` | MOONBEAM |

**Matching order (most specific first):**

1. **Contract + chain match (best):** `asset.contract.identifier` (lowercase) vs DeBank
   token `id` (lowercase), on the same chain. This is the most precise match.
2. **Symbol + chain match:** For native tokens (no contract), match by `asset.symbol`
   (case-insensitive) AND DeBank `chain` matching the TRES platform for that balance row.
   This correctly handles the common case where a wallet holds ETH on both Ethereum and
   Arbitrum — each TRES balance row matches its corresponding DeBank per-chain entry.
3. **Symbol-only match (last resort):** If a TRES native token balance cannot be matched
   to any specific DeBank chain entry, fall back to symbol-only matching. This handles
   edge cases where TRES or DeBank uses a different chain label.
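
The matching order can be sketched as three passes over one wallet's rows. `match_balances` is hypothetical, the chain map is abbreviated, and each TRES row is assumed to carry a `platform` key (the Step 2 query does not select one, so it must be attached beforehand).

```python
# Abbreviated copy of the chain ID mapping table
CHAIN_TO_PLATFORM = {"eth": "ETHEREUM", "arb": "ARBITRUM", "op": "OPTIMISM"}


def match_balances(rows, tokens):
    """Hypothetical helper: return (pairs, missing rows, untracked tokens)."""
    def contract(row):
        info = row["asset"].get("contract") or {}
        return (info.get("identifier") or "").lower()

    def same_chain(row, tok):
        # Assumption: each row has been tagged with a `platform` key
        return CHAIN_TO_PLATFORM.get(tok["chain"]) == row["platform"]

    def same_symbol(row, tok):
        return row["asset"]["symbol"].lower() == tok["symbol"].lower()

    tiers = [
        # 1. Contract + chain
        lambda r, t: bool(contract(r)) and contract(r) == t["id"].lower() and same_chain(r, t),
        # 2. Symbol + chain (native tokens only)
        lambda r, t: not contract(r) and same_symbol(r, t) and same_chain(r, t),
        # 3. Symbol only (native tokens only)
        lambda r, t: not contract(r) and same_symbol(r, t),
    ]

    pairs, missing, untracked = [], list(rows), list(tokens)
    for rule in tiers:
        unmatched = []
        for row in missing:
            idx = next((i for i, t in enumerate(untracked) if rule(row, t)), None)
            if idx is None:
                unmatched.append(row)
            else:
                # Consume the token so no other row can claim it
                pairs.append((row, untracked.pop(idx)))
        missing = unmatched
    return pairs, missing, untracked
```

Each pass finishes for every row before the next begins, so a symbol-only fallback cannot take a DeBank entry that another row matches by chain.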

### Step 7 — Match DeFi position underlying tokens

This step is critical: it compares the tokens underlying each DeFi position in TRES with those DeBank reports.

#### 7a. Filter out position NFT rows

Remove position NFT tokens from the regular comparison (e.g. `UNI-V3-POS`, `RCL`, `SAB-LOCKUP`, `SLP`, `STEER`, `UNI-V4-POS`). These are replaced by the underlying token rows from positions.
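
A minimal sketch, assuming a symbol denylist is enough. `drop_position_tokens` is hypothetical, and the set holds only the example symbols, so it is not exhaustive.

```python
# Assumption: only the example symbols; extend as new protocols appear
POSITION_SYMBOLS = {"UNI-V3-POS", "RCL", "SAB-LOCKUP", "SLP", "STEER", "UNI-V4-POS"}


def drop_position_tokens(balances):
    """Hypothetical helper: keep balances whose symbol is not a position token."""
    return [b for b in balances
            if b["asset"]["symbol"].upper() not in POSITION_SYMBOLS]
```

Symbols are not unique across contracts, so an unrelated token that shares one of these symbols would also be dropped. Filtering on the contract address avoids that.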

#### 7b. Process TRES positions

From `getStatelessWalletsPositions` results, for each position:
1. Aggregate `children` by symbol — a position may have multiple entries for the same token (e.g. supply + unclaimed rewards in QuickSwap or Uniswap V4), so sum the amounts
2. Use `displayName` to identify the protocol and token composition

```python
# Example: aggregate children for a position
def aggregate_children(children):
    agg = {}
    for c in children:
        sym = c['symbol']
        amt = float(c['amount']) if isinstance(c['amount'], str) else c['amount']
        if sym not in agg:
            agg[sym] = {'amount': 0, 'assetIdentifier': c.get('assetIdentifier', '')}
        agg[sym]['amount'] += amt
    return agg
```

#### 7c. Process DeBank positions

From `all_complex_protocol_list`, for each protocol's `portfolio_item_list`:
1. Extract `asset_token_list` for supply tokens and `reward_token_list` for rewards
2. Use protocol `name` and item `name` (e.g. "Lending", "Liquidity Pool") as the position label
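
A sketch of the extraction. `extract_positions` and its output keys are hypothetical. It assumes `asset_token_list` sits on the portfolio item, `reward_token_list` sits under the item's `detail` object, and each token has `symbol`, `amount`, and `price`; confirm these against a live response.

```python
def extract_positions(protocols):
    """Hypothetical helper: flatten DeBank protocols into one row per token."""
    rows = []
    for proto in protocols:
        for item in proto.get("portfolio_item_list") or []:
            label = f'{proto["name"]} {item["name"]}'
            # Assumption: rewards are nested under `detail`
            detail = item.get("detail") or {}
            sources = [("supply", item.get("asset_token_list")),
                       ("reward", detail.get("reward_token_list"))]
            for kind, tokens in sources:
                for tok in tokens or []:
                    rows.append({"label": label, "kind": kind,
                                 "symbol": tok["symbol"],
                                 "amount": float(tok["amount"]),
                                 "price": tok.get("price")})
    return rows
```

Supply and reward rows stay separate here. Before summing them by symbol, check whether `asset_token_list` already includes reward amounts; if it does, summing would double-count them.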

#### 7d. Compare position tokens

Match DeBank protocol positions to TRES positions by:
1. Protocol name match (case-insensitive, first word)
2. Token symbol overlap between children

For each matched position token:
- **If TRES data exists:** Compare amounts, compute delta %, assign match/minor/major status
- **If no TRES data:** Assign `position` status (purple badge)
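
The two matching criteria can be sketched as a lookup. `first_word` and `find_tres_position` are hypothetical. The sketch assumes `displayName` begins with the protocol name and, when several positions qualify, picks the one with the most shared symbols.

```python
import re


def first_word(name):
    """Hypothetical helper: lowercase text before the first space or hyphen."""
    return re.split(r"[\s-]+", name.strip().lower())[0]


def find_tres_position(debank_name, debank_symbols, tres_positions):
    """Hypothetical helper: return the best TRES position, or None."""
    wanted = {s.upper() for s in debank_symbols}
    best, best_overlap = None, 0
    for pos in tres_positions:
        # Assumption: displayName starts with the protocol name
        if first_word(pos["displayName"]) != first_word(debank_name):
            continue
        overlap = len(wanted & {c["symbol"].upper() for c in pos["children"]})
        if overlap > best_overlap:  # requires at least one shared symbol
            best, best_overlap = pos, overlap
    return best
```

A `None` result means there is no TRES data, so the DeBank tokens get the `position` status.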

### Step 8 — Build and render the report

Create **two outputs**:
1. **Interactive HTML file** — Dark-themed, with filter buttons, collapsible wallet cards, dedicated DeFi Positions section per wallet
2. **PDF report** — Landscape A4, all wallet tables expanded, using reportlab

Save both to the outputs directory.

---

## Report Layout — CRITICAL

### DeFi Positions must be visually separated

Each wallet card in the report MUST have **two distinct sections**:

1. **DeFi Positions section** (top, purple-themed) — A dedicated box with purple border and dark purple background (`#1a1033` bg, `#7c3aed` border) showing all position-related rows. This section appears BEFORE the regular token table.

2. **Regular tokens table** (below) — Standard token balance comparison rows.

### Position asset indicator

Every position asset row MUST have a **purple dot indicator** (CSS circle, 8px, `#a855f7`) next to the asset name. This ensures positions are instantly recognizable:

```html
<span style="display:inline-block;width:8px;height:8px;background:#a855f7;border-radius:50%;margin-right:6px;vertical-align:middle;"></span>
```

> **Do NOT use emojis or inline SVGs** — they may not render in all viewers. Use pure CSS shapes only.

### Position rows show dual badges

Position rows that have a TRES match show TWO badges:
- A `POSITION` badge (purple)
- A match-status badge (`MATCH`/`MINOR`/`MAJOR`)

### Auto-expand wallets with positions

Wallet cards that contain DeFi positions should be auto-expanded (`<details open>`) so positions are immediately visible.
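
A minimal sketch that combines these layout rules in one card. The function names, the `badge` CSS classes, and the row keys (`symbol`, `status`) are assumptions, and the amount columns are omitted for brevity.

```python
from html import escape

DOT = ('<span style="display:inline-block;width:8px;height:8px;background:#a855f7;'
       'border-radius:50%;margin-right:6px;vertical-align:middle;"></span>')


def badge(label):
    # Assumption: the stylesheet defines .badge plus one class per status
    return f'<span class="badge {label.lower()}">{label}</span>'


def position_row(row):
    """Hypothetical helper: purple dot, plus a second badge when TRES data exists."""
    badges = badge("POSITION")
    if row["status"] != "position":
        badges += badge(row["status"].upper())
    return f'<tr><td>{DOT}{escape(row["symbol"])}</td><td>{badges}</td></tr>'


def wallet_card(name, positions, token_table_html):
    """Hypothetical helper: positions box first, regular token table second."""
    box = ""
    if positions:
        rows = "".join(position_row(p) for p in positions)
        box = ('<div style="background:#1a1033;border:1px solid #7c3aed;">'
               f"<table>{rows}</table></div>")
    tag = "<details open>" if positions else "<details>"
    return f"{tag}<summary>{escape(name)}</summary>{box}{token_table_html}</details>"
```

Token symbols are set by whoever deploys the contract, so they are escaped before being written into the HTML.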

---

## Number Formatting Rules

### Token amounts
- Max **3 decimal places** for all amounts
- Amounts ≥ 1,000: use comma separator with 3 decimals (e.g., `846,492.356`)
- Amounts < 1,000: use 3 decimals (e.g., `0.386`)
- Very small amounts (< 0.000001): use scientific notation (e.g., `3.54e-07`)
- Null/missing: show em dash `—`

```javascript
function formatAmount(n) {
  if (n === null || n === undefined) return '\u2014';
  if (Math.abs(n) < 0.000001) return n.toExponential(2);
  if (Math.abs(n) >= 1000) return n.toLocaleString('en-US', {minimumFractionDigits: 2, maximumFractionDigits: 3});
  return n.toFixed(3);
}
```

### Fiat values
- Shown in **parentheses** next to every token amount: `846,492.356 ($17,562.21)`
- Shown in **parentheses** next to every delta %: `5.33% ($81.21)`
- Format: `($X,XXX.XX)` — always 2 decimal places, comma-separated thousands
- Null/missing: omit entirely (no empty parentheses)
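
The PDF is built with reportlab, so the same rules are also needed in Python. A minimal sketch follows; `format_amount` and `with_fiat` are hypothetical names.

```python
def format_amount(n):
    """Hypothetical helper: apply the token amount rules."""
    if n is None:
        return "\u2014"
    if abs(n) < 0.000001:
        return f"{n:.2e}"
    return f"{n:,.3f}"  # the comma appears only from 1,000 upward


def with_fiat(text, fiat):
    """Hypothetical helper: append ($X,XXX.XX), or nothing if fiat is missing."""
    return text if fiat is None else f"{text} (${fiat:,.2f})"


print(with_fiat(format_amount(846492.356), 17562.21))  # 846,492.356 ($17,562.21)
print(with_fiat("5.33%", 81.21))                       # 5.33% ($81.21)
```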

### Fiat value computation — CRITICAL

**Use a single price source** (DeBank's token price) to compute fiat values for **both** the TRES and DeBank columns. This ensures:
- When amounts match, the fiat delta is $0 (not inflated by pricing source differences)
- The fiat delta next to delta % represents the actual USD value of the amount discrepancy

```python
# For regular tokens:
price = debank_token['price']  # single source
tres_fiat = tres_amount * price
debank_fiat = debank_amount * price
delta_fiat = abs(tres_amount - debank_amount) * price

# For position tokens — same principle:
price = debank_asset_token['price']
tres_fiat = tres_aggregated_amount * price
debank_fiat = debank_amount * price
delta_fiat = abs(tres_aggregated_amount - debank_amount) * price
```

**Do NOT** use TRES `fiatValue` for the TRES column and DeBank price for the DeBank column — this creates misleading fiat deltas when TRES and DeBank use different token prices.

---

## Native Token Matching (Multi-Chain Wallets)

Native tokens (ETH, BNB, etc.) often appear on multiple chains in TRES for a single
wallet (e.g., ETH on Ethereum + ETH on Arbitrum). DeBank's `all_token_list` returns
**separate per-chain entries** with a `chain` field — it does NOT aggregate them.

**Rule: match per-chain first, aggregate only as a last resort.**

1. **Per-chain match (default):** For each TRES native token balance, use the balance's
   platform context to find the corresponding DeBank entry by symbol + chain. For example,
   a wallet with 0.00956 ETH on Ethereum and 0.001168 ETH on Arbitrum should produce two
   separate comparison rows — one matched to DeBank's `chain: "eth"` entry and one to
   `chain: "arb"`.

2. **Aggregation fallback (rare):** Only aggregate TRES balances across chains when
   DeBank returns fewer entries than TRES for the same symbol. This can happen if DeBank
   merges certain bridged token balances. When aggregating, add a note like
   `"Aggregated: ETH (eth) + ETH (arb)"`.

**Why this matters:** Blindly aggregating before comparing creates false discrepancies.
If Ethereum ETH matches perfectly but Arbitrum ETH has a gap, aggregation masks the
Ethereum match and produces a single misleading delta. Per-chain matching preserves
granularity and makes it easy to identify exactly which chain is out of sync.
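
A sketch of the rule with worked numbers. `compare_native` and `delta_pct` are hypothetical, the delta is assumed to be relative to the DeBank amount, and the DeBank balances are made up for illustration (the TRES balances are the ones from the per-chain example).

```python
def delta_pct(tres, debank):
    # Assumption: the DeBank amount is the (non-zero) baseline
    return 100 * abs(tres - debank) / debank


def compare_native(symbol, tres, debank):
    """Hypothetical helper: `tres` and `debank` map chain ID to amount."""
    if debank and len(debank) < len(tres):
        # Fallback: DeBank has fewer entries, so compare totals
        note = "Aggregated: " + " + ".join(f"{symbol} ({c})" for c in tres)
        return [(note, sum(tres.values()), sum(debank.values()))]
    # Default: one row per chain; None marks a missing DeBank entry
    return [(f"{symbol} ({c})", amt, debank.get(c)) for c, amt in tres.items()]


tres = {"eth": 0.00956, "arb": 0.001168}
debank = {"eth": 0.00956, "arb": 0.0006}  # hypothetical values

for label, t, d in compare_native("ETH", tres, debank):
    print(label, f"{delta_pct(t, d):.2f}%")  # ETH (eth) 0.00%, ETH (arb) 94.67%

print(f"{delta_pct(sum(tres.values()), sum(debank.values())):.2f}%")  # 5.59%
```

With these numbers, per-chain matching reports one Match and one Major, while blind aggregation collapses both into a single Minor row.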

---

## Status Badges

| Badge | Color | Hex | Meaning |
|---|---|---|---|
| **Match** | Green | `#22c55e` | Delta < 1% |
| **Minor** | Orange | `#f59e0b` | Delta 1–10% |
| **Major** | Red | `#ef4444` | Delta > 10% |
| **Missing** | Grey | `#6b7280` | Asset in TRES but not found in DeBank |
| **Untracked** | Blue | `#3b82f6` | Asset in DeBank but not tracked in TRES |
| **Position** | Purple | `#a855f7` | DeFi position token (with or without TRES data) |
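
A minimal sketch of status assignment for a token row. `classify` is hypothetical. The table does not define the delta, so this assumes it is measured against the DeBank amount, that exactly 1% and exactly 10% are Minor, and that a zero DeBank amount against a non-zero TRES amount is Major.

```python
def classify(tres, debank):
    """Hypothetical helper: return (status, delta %); None means the side is absent."""
    if debank is None:
        return "missing", None
    if tres is None:
        return "untracked", None
    if debank == 0:
        # Assumption: avoid dividing by zero; any gap from zero is unbounded
        delta = 0.0 if tres == 0 else float("inf")
    else:
        # Assumption: DeBank is the baseline
        delta = 100 * abs(tres - debank) / abs(debank)
    if delta < 1:
        return "match", delta
    if delta <= 10:
        return "minor", delta
    return "major", delta
```

Position rows can reuse the same thresholds for their second badge.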

---

## Report Sections

The rendered report (both HTML and PDF) includes:

1. **Summary cards** — Wallets checked, assets compared, matched, minor, major, missing, untracked, positions, and match rate %
2. **Filter bar** (HTML only) — Buttons to filter by status: All, Match, Minor, Major, Missing, Untracked, Position
3. **Per-wallet card** containing:
   - **DeFi Positions box** (purple-themed, at top) — Position assets with purple dot indicator, protocol label, dual status badges
   - **Regular tokens table** — Each asset with symbol, chain, TRES amount (+ fiat), DeBank amount (+ fiat), delta % (+ fiat delta), status badge
4. **Skipped wallets** — List of wallets not validated and the reason why
5. **Notes & Caveats** — Sync lag, DeFi positions explanation, native token aggregation, price filter, missing/untracked explanations
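
A sketch of the summary card counts. `summarize` and the row keys (`status`, `is_position`) are hypothetical. It assumes "assets compared" covers only rows with amounts on both sides, and that the match rate is matches divided by that count.

```python
from collections import Counter


def summarize(rows_by_wallet):
    """Hypothetical helper: `rows_by_wallet` maps a wallet to its report rows."""
    rows = [r for wallet_rows in rows_by_wallet.values() for r in wallet_rows]
    counts = Counter(r["status"] for r in rows)
    # Assumption: only rows with both a TRES and a DeBank amount are "compared"
    compared = counts["match"] + counts["minor"] + counts["major"]
    return {
        "wallets": len(rows_by_wallet),
        "compared": compared,
        **{s: counts[s] for s in ("match", "minor", "major", "missing", "untracked")},
        # Counts every position row, with or without TRES data
        "positions": sum(1 for r in rows if r.get("is_position")),
        "match_rate": 100 * counts["match"] / compared if compared else None,
    }
```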

---

## Important Caveats

- **Sync lag:** TRES balances reflect the last sync time. Recent on-chain activity may show as a discrepancy.
- **DeFi positions:** Underlying tokens from LP, staking, and lending positions are shown as individual rows in a dedicated purple section. Both TRES and DeBank amounts are compared where TRES position data is available. Active LP positions will naturally show some discrepancy because TRES and DeBank snapshot at different times.
- **Native token matching:** ETH, BNB, etc. are matched per-chain first (using DeBank's `chain` field mapped to TRES platforms). Multi-chain balances are only aggregated as a fallback when DeBank returns fewer entries than TRES for the same symbol.
- **Multi-chain coverage:** DeBank `all_token_list` covers all chains; tokens on chains not configured in TRES appear as "Untracked."
- **Price filter:** Tokens with `price < $0.01` (zero-price, null, or micro-cap) are excluded from all reports.
- **Missing in DeBank:** Typically spam/airdrop tokens (HEX, ASCZBR, etc.) that DeBank filters out.
- **Untracked in TRES:** Tokens on chains not configured in TRES, or small dust amounts.

---

## Error Handling

| Situation | Response |
|---|---|
| DeBank `401` error | Display "Invalid API key" in artifact |
| DeBank `429` error | Display "Rate limited — reload in 60s" |
| Empty token list for non-empty wallet | Flag wallet as suspicious |
| Non-EVM wallet | Skip and list in "Skipped wallets" section |
| `internalAccount` positions timeout | Use `getStatelessWalletsPositions` per wallet/platform/application instead |
| `getStatelessWalletsPositions` returns empty | Ensure `application` parameter is provided; without it the query returns empty |
| Position ID not extractable | Skip that position (don't crash) |
| `amount` field is string not number | Always cast with `float()` before arithmetic |
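
A minimal sketch of the DeBank-related rows. `check_debank_response` is hypothetical, and the wording of the suspicious-wallet flag and the catch-all message are assumptions.

```python
def check_debank_response(status, tokens, tres_balance_count):
    """Hypothetical helper: return a message to display, or None if all is well."""
    if status == 401:
        return "Invalid API key"
    if status == 429:
        return "Rate limited \u2014 reload in 60s"
    if status != 200:
        return f"Unexpected DeBank status {status}"  # assumption: catch-all wording
    if not tokens and tres_balance_count > 0:
        return "Suspicious: no DeBank tokens for a non-empty wallet"  # assumed wording
    return None
```

`curl -s` prints only the response body, so add `-w '%{http_code}'` to capture the status code. Run the empty-list check before the price filter, otherwise a wallet holding only sub-cent tokens is flagged by mistake.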

---

## Next Steps (after report renders)

- **Re-run** — Rebuild the report with fresh data at any time
- **Drill down** — For any Major discrepancy, inspect the specific asset across platforms in TRES to identify which chain is out of sync
- **Position discrepancies** — Minor discrepancies on active LP positions are expected due to different snapshot times between TRES and DeBank
