---
name: tres-cost-basis
description: >
  Manage cost basis calculation in TRES Finance: check status, view/change strategy
  (FIFO, LIFO, AVG, MAX_GAINS, MAX_LOSSES, FIFO_IMPAIRMENT), trigger recalculation,
  review financial issues, manage reevaluations/impairments, set bulk fiat prices,
  configure spec-ID lot disposal rules, view per-asset cost basis results, and
  export cost basis reports. Trigger this skill whenever the user asks about cost basis,
  gains/losses, realized gains, unrealized gains, COGS, inventory lots, tax lots,
  cost basis strategy, reevaluation, impairment, fiat value override, spec-ID rules,
  financial issues (negative balance, missing fiat), or anything related to how
  their crypto assets are costed. Also trigger when the user says "calculate cost basis",
  "what is my cost basis strategy", "show me financial issues", "create a reevaluation",
  "run cost basis", "change strategy to LIFO", or similar.
compatibility: "Requires TRES Finance MCP connector"
---

# TRES Finance — Cost Basis Management

End-to-end skill for managing cost basis calculation, strategy configuration,
reevaluations, financial issue review, and related operations in TRES Finance.

---

## MCP Server

All calls use the `user-tres-finance` MCP server (the TRES Finance MCP connector).

All variable keys and nested input fields MUST use **camelCase** (e.g. `assetClassId`, not `asset_class_id`).

---

## Step 1 — Authenticate and confirm org

Call `get_viewer` with no arguments. Confirm the org name with the user if there
is any ambiguity.

---

## Step 2 — Ensure a cost basis strategy is defined (gate before calculation)

Before any cost basis calculation can run, the organization must have a strategy
defined. This step is a **prerequisite gate** — run it automatically whenever the
user wants to calculate cost basis (Section D), or when they first ask for help
with cost basis.

1. Fetch the current strategy using the query in Section B.
2. If `defaultStrategy` holds a valid value (FIFO, LIFO, etc.), the strategy is
   already set. Inform the user and **skip to item 5**:
   > "Your cost basis strategy is set to [STRATEGY]. Proceeding."
3. If no strategy is configured (the query returns null or an error), present
   the user with all available methods and ask them to choose:

   > "Before calculating cost basis, you need to choose a costing method.
   > Here are the available strategies:
   >
   > 1. **FIFO** — First-in, first-out. Earliest acquired lots are disposed first. The most common method.
   > 2. **LIFO** — Last-in, first-out. Most recently acquired lots are disposed first.
   > 3. **AVG** — Weighted average cost across all lots.
   > 4. **MAX_GAINS** — Disposes lowest-cost lots first, maximizing realized gains.
   > 5. **MAX_LOSSES** — Disposes highest-cost lots first, maximizing realized losses (useful for tax-loss harvesting).
   > 6. **FIFO_IMPAIRMENT** — FIFO with impairment accounting support (for orgs using impairment write-downs).
   >
   > Which method would you like to use?"

4. Once the user picks a strategy, set it using the mutation in Section C
   (with an empty `strategyPeriods` array if they just want a single default).
5. Then proceed to the requested operation (typically Section D — trigger calculation).

This gate ensures no calculation runs without an explicit strategy choice.
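
A minimal sketch of the gate, assuming the Section B result arrives as a parsed
GraphQL `data` object and that a failed query is passed in as `None`. Both helper
names are hypothetical.

```python
from typing import Optional

STRATEGIES = ("FIFO", "LIFO", "AVG", "MAX_GAINS", "MAX_LOSSES", "FIFO_IMPAIRMENT")


def configured_strategy(data: Optional[dict]) -> Optional[str]:
    """Hypothetical helper: return the default strategy, or None if unset."""
    # Assumption: None stands for a failed query; nested fields may be null.
    payload = (data or {}).get("getCostBasisStrategyByDate") or {}
    strategy = (payload.get("response") or {}).get("defaultStrategy")
    return strategy if strategy in STRATEGIES else None


def single_default_variables(choice: str) -> dict:
    """Hypothetical helper: Section C variables for one default and no periods."""
    if choice not in STRATEGIES:
        raise ValueError(f"unknown strategy: {choice}")
    return {"defaultStrategy": choice, "strategyPeriods": []}
```

When `configured_strategy` returns `None`, ask the user to choose and pass the
answer to `single_default_variables`.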

---

## Step 3 — Run cost basis calculation

After confirming strategy, check the current calculation status (Section A) and
offer to run or re-run the calculation:

1. Fetch status using the query in Section A.
2. If `status` is `IN_PROGRESS`, inform the user it's already running and offer
   to wait. If they accept, skip the trigger and go straight to polling (item 6):
   > "Cost basis calculation is currently in progress (started at [time]). Would you like me to wait for it to finish?"
3. If `status` is `DONE`, show when it last ran and ask:
   > "Cost basis was last calculated on [lastFinishedAt]. Would you like to
   > recalculate now, or view the existing results?"
4. If `status` is `ITEM_NOT_FOUND`, cost basis has never been calculated for this
   org. Proceed directly to the trigger (item 5).
5. When the user confirms (or on first-time run), trigger the calculation
   using the mutation in Section D.
6. **Poll status** every ~10 seconds until `status = "DONE"`.
7. Once done, automatically proceed to show results per asset (Section E)
   and financial issues (Section F).

This step ensures the user always has fresh results and understands the
calculation state before viewing data.
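
The branching in this step can be sketched as a small lookup from status to next
action. The function name and the returned action labels are hypothetical; only
the three status values come from the API.

```python
def next_action(status: str, user_wants_recalc: bool = False) -> str:
    """Hypothetical helper: map a calculation status to the next step."""
    if status == "IN_PROGRESS":
        return "offer_wait"  # never trigger a second run on top of a live one
    if status == "ITEM_NOT_FOUND":
        return "trigger"  # first-time run
    if status == "DONE":
        return "trigger" if user_wants_recalc else "show_results"
    raise ValueError(f"unexpected status: {status}")
```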

---

## Available operations

Based on the user's request, follow the appropriate section below.
Many users will come in with a general question like "help me with cost basis" —
in that case, run Steps 1–3 (authenticate, check strategy, run calculation),
then show results.

---

## A. Check cost basis calculation status

Use this when the user asks whether cost basis is running, done, or when it last ran.

```graphql
query CostBasisGetStatus {
  costBasisGetStatus {
    status
    firstStartedAt
    lastFinishedAt
    updatedAt
  }
}
```

`status` values: `DONE`, `IN_PROGRESS`, `ITEM_NOT_FOUND` (never calculated).

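Report the status clearly. If `IN_PROGRESS`, let the user know it's still running
and they should wait. If `DONE`, report when it last finished (`lastFinishedAt`).
If `ITEM_NOT_FOUND`, say that cost basis has not been calculated for this org yet.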

---

## B. View current cost basis strategy

Fetches the default strategy and any date-specific strategy overrides.

```graphql
query GetCostBasisStrategyByDate {
  getCostBasisStrategyByDate {
    response {
      strategyPeriods {
        startDate
        endDate
        strategy
      }
      defaultStrategy
    }
  }
}
```

Present the default strategy and any period overrides clearly. Strategies:
`FIFO`, `LIFO`, `AVG`, `MAX_GAINS`, `MAX_LOSSES`, `FIFO_IMPAIRMENT`.

Explain what each means if the user asks:
- **FIFO** — First-in, first-out. Earliest acquired lots are sold first.
- **LIFO** — Last-in, first-out. Most recently acquired lots are sold first.
- **AVG** — Weighted average cost across all lots.
- **MAX_GAINS** — Sells lowest-cost lots first, maximizing realized gains.
- **MAX_LOSSES** — Sells highest-cost lots first, maximizing realized losses (tax-loss harvesting).
- **FIFO_IMPAIRMENT** — FIFO with impairment accounting support.
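
To show how lot ordering changes the realized gain, here is a simplified sketch
with made-up lots. It illustrates the definitions above and is not the TRES
calculation engine. It ignores fees and leaves out `FIFO_IMPAIRMENT`; the function
name is hypothetical.

```python
from decimal import Decimal


def realized_gain(lots, qty, sale_price, strategy):
    """Hypothetical helper. `lots` is (quantity, unit_cost) pairs, oldest first."""
    held = sum(q for q, _ in lots)
    if qty > held:
        raise ValueError("disposal exceeds inventory")
    if strategy == "AVG":
        # Every unit carries the weighted average cost of all lots.
        cogs = qty * sum(q * c for q, c in lots) / held
        return qty * sale_price - cogs
    order = {
        "FIFO": list(lots),
        "LIFO": list(reversed(lots)),
        "MAX_GAINS": sorted(lots, key=lambda lot: lot[1]),
        "MAX_LOSSES": sorted(lots, key=lambda lot: lot[1], reverse=True),
    }[strategy]
    cogs, remaining = Decimal(0), qty
    for lot_qty, unit_cost in order:
        take = min(lot_qty, remaining)  # consume lots until the disposal is covered
        cogs += take * unit_cost
        remaining -= take
    return qty * sale_price - cogs


# Illustrative data: four 1-unit lots bought at 200, 100, 400, then 300.
lots = [(Decimal(1), Decimal(cost)) for cost in (200, 100, 400, 300)]
gains = {
    s: realized_gain(lots, Decimal(1), Decimal(250), s)
    for s in ("FIFO", "LIFO", "AVG", "MAX_GAINS", "MAX_LOSSES")
}
```

Selling one unit at 250 gives a gain of 50 under FIFO, -50 under LIFO, 0 under
AVG, 150 under MAX_GAINS, and -150 under MAX_LOSSES.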

---

## C. Update cost basis strategy

Use when the user wants to change the default strategy or set strategy periods.

**Always confirm with the user before executing** — changing strategy affects all
future cost basis calculations and requires a recalculation.

```graphql
mutation UpdateCostBasisStrategyByDate(
  $defaultStrategy: CostBasisStrategy!,
  $strategyPeriods: [CBStrategyPeriodInput]!
) {
  updateCostBasisStrategyByDate(
    defaultStrategy: $defaultStrategy,
    strategyPeriods: $strategyPeriods
  ) {
    success
    message
  }
}
```

Variables example:
```json
{
  "defaultStrategy": "FIFO",
  "strategyPeriods": [
    {
      "startDate": "2024-01-01T00:00:00Z",
      "endDate": "2024-12-31T23:59:59Z",
      "strategy": "LIFO"
    }
  ]
}
```

`CostBasisStrategy` enum values: `FIFO`, `FIFO_IMPAIRMENT`, `LIFO`, `AVG`, `MAX_GAINS`, `MAX_LOSSES`.

If updating to a period-based config, first fetch the existing periods (Section B)
so you don't accidentally overwrite them — the mutation replaces ALL periods.

After a successful strategy change, ask the user if they want to trigger a
cost basis recalculation (Section D).
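
A sketch of adding one period without dropping the others. It assumes every period
has ISO 8601 `startDate` and `endDate` values and that overlapping periods should be
rejected client-side (how the API treats overlaps is not documented here). The
helper names are hypothetical.

```python
from datetime import datetime


def _ts(value: str) -> datetime:
    # fromisoformat() accepts a trailing "Z" only from Python 3.11 onward.
    return datetime.fromisoformat(value.replace("Z", "+00:00"))


def variables_with_period(current: dict, new: dict) -> dict:
    """Hypothetical helper. `current` is the Section B `response` object."""
    existing = list(current.get("strategyPeriods") or [])
    for period in existing:
        # Assumption: overlapping periods are a mistake, so stop and ask the user.
        if (_ts(new["startDate"]) <= _ts(period["endDate"])
                and _ts(period["startDate"]) <= _ts(new["endDate"])):
            raise ValueError(f"overlaps existing period starting {period['startDate']}")
    periods = sorted(existing + [new], key=lambda p: _ts(p["startDate"]))
    return {"defaultStrategy": current["defaultStrategy"], "strategyPeriods": periods}
```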

---

## D. Trigger cost basis calculation

**Prerequisite**: Before triggering, run **Step 2** (strategy gate) to ensure a
strategy is defined. If none is set, the user must choose one first.

Starts (or restarts) the cost basis calculation. Can target specific assets or
recalculate everything.

```graphql
mutation TriggerCostBasis($assetClassIds: [Int]) {
  triggerCostBasis(assetClassIds: $assetClassIds) {
    success
  }
}
```

- To recalculate **everything**: pass `assetClassIds: null` (or omit it).
- To recalculate **specific assets**: pass an array of asset class IDs, e.g. `[42, 88]`.

To find asset class IDs, query `assetBalance` or `assetClass` first:
```graphql
query AssetClasses($limit: Int) {
  assetClass(limit: $limit) {
    results { id symbol name }
  }
}
```
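
A sketch of turning symbols into the `[Int]` list the mutation expects; the helper
name is hypothetical.

```python
def resolve_asset_class_ids(results: list, symbols: list) -> list:
    """Hypothetical helper. `results` is the `assetClass.results` list."""
    ids = []
    for symbol in symbols:
        matches = [r for r in results if (r["symbol"] or "").upper() == symbol.upper()]
        if len(matches) != 1:
            # Zero or several matches: ask the user instead of guessing.
            raise LookupError(f"{len(matches)} asset classes match {symbol}")
        ids.append(int(matches[0]["id"]))
    return ids
```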

### After triggering — poll until completion

After a successful trigger (`success: true`), **poll the status** using the
query from Section A. The calculation typically takes 10–60 seconds for small
orgs but can take minutes for large ones.

```
1. Trigger → success: true
2. Poll costBasisGetStatus every ~10 seconds
3. When status = "DONE" → show results (Section E) and financial issues (Section F)
```

Do NOT present results or offer report downloads until status is `DONE`.
While `IN_PROGRESS`, show a brief wait message to the user.
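
A minimal polling sketch. `get_status` is a hypothetical callable that returns the
`costBasisGetStatus` object. The `max_polls` cap is the sketch's own choice.

```python
import time
from typing import Callable


def wait_for_done(
    get_status: Callable[[], dict],
    interval_s: float = 10.0,
    max_polls: int = 60,  # cap: about 10 minutes at the default interval
    sleep: Callable[[float], None] = time.sleep,
) -> bool:
    """Hypothetical helper: True once the status is DONE."""
    for _ in range(max_polls):
        state = get_status()
        if state["status"] == "DONE":
            return True
        sleep(interval_s)
    return False
```

On `False`, tell the user the calculation is still running.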

---

## E. View cost basis results per asset

Shows the cost basis breakdown per asset-wallet pair — total cost, realized
gains, COGS, running inventory, and more.

**Important**: Use the `assetBalance` query (NOT `organizationBalance`). The
`assetBalance` query returns per-wallet asset rows, each with a nested
`costBasis` field from `FifoCostBasisQuery`.

```graphql
query AssetBalanceWithCostBasis($limit: Int, $offset: Int) {
  assetBalance(limit: $limit, offset: $offset) {
    totalCount
    results {
      asset {
        symbol
        name
      }
      belongsTo {
        name
      }
      calculatedBalance
      assetFifoCostBasis
      totalProfitLoss
      costBasis {
        costBasis
        totalRealizedGains
        totalShortTermRealizedGains
        totalLongTermRealizedGains
        totalCost
        totalRunningInventoryQuantity
        cogs
        proceeds
        runningBalance
      }
    }
  }
}
```

Variables: `{"limit": 50, "offset": 0}`

Paginate if `totalCount` > 50 — increment `offset` by 50 and fetch again until
all results are retrieved.
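
A sketch of that loop, assuming a hypothetical `fetch_page` callable that runs the
query with the given variables and returns the `assetBalance` object.

```python
from typing import Callable


def fetch_all(fetch_page: Callable[[dict], dict], limit: int = 50) -> list:
    """Hypothetical helper: collect every row from a limit/offset query."""
    rows, offset = [], 0
    while True:
        page = fetch_page({"limit": limit, "offset": offset})
        rows.extend(page["results"])
        offset += limit
        # An empty page also ends the loop, in case totalCount shifts mid-fetch.
        if offset >= page["totalCount"] or not page["results"]:
            return rows
```

The same shape should work for the other queries in this skill that return
`totalCount` and `results`.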

### Key fields explained

- `assetFifoCostBasis` — The total cost basis for this asset-wallet pair (top-level shortcut).
- `totalProfitLoss` — Total realized P&L (top-level shortcut).
- `costBasis` — Nested object with full detail (null if not calculated):
  - `costBasis` / `totalCost` — Total cost of current inventory.
  - `totalRealizedGains` — Net realized gains/losses.
  - `totalShortTermRealizedGains` / `totalLongTermRealizedGains` — Split by holding period.
  - `cogs` — Cost of goods sold for disposals.
  - `proceeds` — Total proceeds from disposals.
  - `totalRunningInventoryQuantity` — Current inventory quantity.
  - `runningBalance` — Running token balance.

### Presenting results — the full picture

After fetching all pages, split the results into two groups:

**Group 1 — Assets with cost basis data** (`costBasis` is not null):
Present as a table sorted by absolute realized P&L descending, with columns:
Asset, Wallet, Holdings, Cost Basis ($), Realized P&L ($).
Use color coding: green/+ for gains, red/- for losses.

**Group 2 — Assets without cost basis** (`costBasis` is null AND `calculatedBalance` != 0):
These are assets where cost basis was NOT calculated — usually because of missing
fiat values, no transactions, or unverified/spam assets. Present them separately
under a clear heading like:

> **Assets without cost basis data:**
> The following assets have balances but no cost basis calculated. This typically
> means they have missing fiat prices that need to be resolved before cost basis
> can be computed.

Show: Asset, Wallet, Holdings, and a note about likely cause (spam token, NFT,
missing fiat, etc.).

**Always show both groups** so the user sees the complete picture. If Group 2
contains any non-trivial assets (not spam/virtual), also run the financial
issues query (Section F) with `severity: "high"` to check for `missing_fiat`
issues, and report them alongside Group 2.
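
A sketch of the split, assuming numeric fields may arrive as strings, numbers, or
null, and using `totalProfitLoss` as the realized P&L sort key. The helper names
are hypothetical.

```python
from decimal import Decimal


def _num(value) -> Decimal:
    # Assumption: null numeric fields are treated as zero.
    return Decimal(str(value)) if value is not None else Decimal(0)


def split_results(rows: list) -> tuple:
    """Hypothetical helper: return (Group 1, Group 2) from `assetBalance` rows."""
    with_basis = [r for r in rows if r["costBasis"] is not None]
    with_basis.sort(key=lambda r: abs(_num(r["totalProfitLoss"])), reverse=True)
    # Rows with no cost basis and a zero balance fall into neither group.
    without_basis = [
        r for r in rows
        if r["costBasis"] is None and _num(r["calculatedBalance"]) != 0
    ]
    return with_basis, without_basis
```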

When missing fiat issues are found, **automatically look up historical prices**
using the pricing query (Section G.1) for each affected asset at the transaction
timestamp. Present the looked-up prices to the user and offer to apply them
using bulk fiat edit (Section G.2).

**Recommended**: Generate an HTML dashboard file with styled tables for both
groups plus a financial issues summary. Save it to the outputs folder and
share the link with the user.
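
A possible building block for the dashboard tables. It assumes cells are already
formatted strings and that `gain` and `loss` are CSS classes you define; the
function names are hypothetical. Cells are escaped because spam token names may
contain markup.

```python
from html import escape


def _cell(text: str) -> str:
    # Hypothetical CSS classes: "gain" (green) and "loss" (red).
    if text.startswith("+$"):
        return f'<td class="gain">{escape(text)}</td>'
    if text.startswith("-$"):
        return f'<td class="loss">{escape(text)}</td>'
    return f"<td>{escape(text)}</td>"


def render_table(headers: list, rows: list) -> str:
    """Hypothetical helper: render one dashboard table as an HTML string."""
    head = "".join(f"<th>{escape(h)}</th>" for h in headers)
    body = "".join("<tr>" + "".join(_cell(c) for c in row) + "</tr>" for row in rows)
    return f"<table><thead><tr>{head}</tr></thead><tbody>{body}</tbody></table>"
```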

Use standard number formatting:
- Fiat values >= $1M: "$X.XXXM", >= $1K: "$X.XXK", else "$X.XX"
- Positive gains: "+" prefix, negative: "-" prefix
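
A sketch of these rules, assuming the $1M and $1K thresholds apply to the absolute
value and the sign goes before the dollar symbol. `format_fiat` is a hypothetical name.

```python
def format_fiat(value: float, signed: bool = False) -> str:
    """Hypothetical helper. Set `signed` for gain/loss columns."""
    magnitude = abs(value)  # assumption: thresholds ignore the sign
    if magnitude >= 1_000_000:
        text = f"${magnitude / 1_000_000:.3f}M"
    elif magnitude >= 1_000:
        text = f"${magnitude / 1_000:.2f}K"
    else:
        text = f"${magnitude:.2f}"
    if value < 0:
        return "-" + text
    return "+" + text if signed and value > 0 else text
```

For example, `format_fiat(1_234_567)` returns `$1.235M` and
`format_fiat(2500, signed=True)` returns `+$2.50K`.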

---

## F. View financial issues

Financial issues are problems detected during cost basis calculation — negative
balances, missing fiat values, circular transfers, etc.

```graphql
query FinancialIssues($limit: Int, $offset: Int, $severity: String) {
  financialIssue(limit: $limit, offset: $offset, severity: $severity) {
    totalCount
    results {
      id
      type
      severity
      message
      balanceImpact
      assetClass {
        id
        symbol
        name
      }
      assetClassId
      internalAccount {
        name
      }
      internalAccountId
      tx {
        identifier
        timestamp
      }
      subTx {
        id
        amount
      }
    }
  }
}
```

### Filter options

**Important**: Filter values must be **lowercase** — the API uses DB-stored values.

- `severity`: `"high"`, `"medium"`, `"low"`
- Do **NOT** filter by `type` directly in the query — instead, fetch all issues
  and filter/group in the presentation. The `type` filter uses internal DB values
  that may not match the display names.

### Actual issue types returned

The `type` field returns lowercase strings like:
- `missing_fiat` — Sub-transaction has no fiat price. Affects cost basis accuracy.
  Can be resolved with bulk fiat edit (Section G).
- `negative_balance` — Inventory went below zero (more sold than acquired). Usually
  means missing inflow transactions.
- `result_was_rounded` — Minor rounding occurred during calculation. Low severity.
- `ignored` — Sub-transaction was skipped (e.g. internal transfer to same account).
- `no_opposite_tx` — Internal transfer has no matching counterpart.
- `circular_internal_sbxs` — Circular dependency in internal transfer matching.

Group results by severity and present HIGH issues first. The most common pattern
is a handful of HIGH severity `missing_fiat` issues plus many LOW severity
`result_was_rounded` issues — summarize the LOW ones as a count rather than
listing each individually.
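
A sketch of that grouping. It lowercases `severity` because the case of the returned
value is not specified here, and it assumes MEDIUM issues are listed in full like
HIGH ones. The helper name is hypothetical.

```python
from collections import Counter


def summarize_issues(issues: list) -> tuple:
    """Hypothetical helper: return (issues to list, LOW counts by type)."""
    detailed = {"high": [], "medium": []}  # insertion order puts HIGH first
    low_counts = Counter()
    for issue in issues:
        severity = issue["severity"].lower()  # assumption: case may vary
        if severity == "low":
            low_counts[issue["type"]] += 1
        else:
            detailed.setdefault(severity, []).append(issue)
    return detailed, low_counts
```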

---

## G. Fix missing fiat values

This is a two-part flow: first look up historical prices, then apply them.

### G.1 — Look up historical token prices

Use the TRES MCP pricing queries to fetch historical prices for tokens with
missing fiat values. These queries go through the platform's pricing engine, which
aggregates prices from CoinGecko, CoinMarketCap, exchanges, and other sources.

**For a single asset at a specific timestamp:**

```graphql
query GetStatelessPricing(
  $platform: Platform!,
  $assetIdentifier: String!,
  $currencies: [Currency]!,
  $timestamp: DateTime
) {
  getStatelessPricing(
    platform: $platform,
    assetIdentifier: $assetIdentifier,
    currencies: $currencies,
    timestamp: $timestamp
  ) {
    prices
    assetClassId
    symbol
  }
}
```

Variables example:
```json
{
  "platform": "ETHEREUM",
  "assetIdentifier": "0x...contractAddress",
  "currencies": ["USD"],
  "timestamp": "2020-11-24T09:01:26Z"
}
```

**For multiple assets at once (by asset class ID):**

```graphql
query GetBatchPricing($requests: [GetBatchPricesByAssetClassRequest]!) {
  getBatchStatelessPricingByAssetClass(requests: $requests) {
    prices
    assetClassId
    symbol
  }
}
```

Variables example:
```json
{
  "requests": [
    {
      "assetClass": "4272",
      "currencies": ["USD"],
      "timestamp": "2018-06-18T19:13:45Z"
    },
    {
      "assetClass": "4272",
      "currencies": ["USD"],
      "timestamp": "2020-11-24T09:01:26Z"
    },
    {
      "assetClass": "9082",
      "currencies": ["USD"],
      "timestamp": "2020-11-27T20:06:54Z"
    }
  ]
}
```

The `prices` field returns a JSON object like `{"usd": 0.015}`.

**How to use this in the missing fiat flow:**

1. From the financial issues (Section F), collect each `missing_fiat` issue's
   `assetClass.id` and `tx.timestamp`.
2. Call `getBatchStatelessPricingByAssetClass` with one request per issue.
3. Present the results to the user:
   > "I found historical prices for the missing fiat transactions:
   > - CHSB on 2018-06-18: $0.015 per token
   > - CHSB on 2020-11-24: $0.085 per token
   > - vBUSD on 2020-11-27: $0.021 per token
   >
   > Would you like me to apply these prices?"
4. If the user confirms, apply them using Section G.2 (bulk fiat edit).
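
Steps 1 and 2 can be sketched as below. The helper name is hypothetical.

```python
def pricing_requests(issues: list, currency: str = "USD") -> list:
    """Hypothetical helper: one batch request per `missing_fiat` issue."""
    return [
        {
            "assetClass": str(issue["assetClass"]["id"]),  # string, as in the example
            "currencies": [currency],
            "timestamp": issue["tx"]["timestamp"],
        }
        for issue in issues
        if issue["type"] == "missing_fiat"
    ]
```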

**Pricing sources to try**: If the default source returns empty, try these
`apiSource` values in order: `COINMARKETCAP`, `CRYPTO_COMPARE`, `REGULAR_FLOW`,
`COINBASE`, `BINANCE`, `KRAKEN`. Pass the `apiSource` field in the request:

```json
{
  "requests": [
    { "assetClass": "4272", "currencies": ["USD"], "timestamp": "2020-11-24T09:01:26Z", "apiSource": "COINMARKETCAP" }
  ]
}
```

**Important**: The pricing query returns `prices: {}` (empty object) when no
price data is available — this is common for obscure, delisted, or DeFi-wrapped
tokens. Try multiple sources before giving up.

If ALL pricing sources return empty for a token, inform the user and ask them
to provide a manual price. Suggest approximate values if you know the token
(e.g. BUSD-pegged tokens ≈ $1.00).
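
A sketch of the fallback order. `fetch_prices` is a hypothetical callable that sends
one batch request and returns its `prices` object.

```python
from typing import Callable

FALLBACK_SOURCES = (
    "COINMARKETCAP", "CRYPTO_COMPARE", "REGULAR_FLOW", "COINBASE", "BINANCE", "KRAKEN",
)


def price_with_fallback(
    fetch_prices: Callable[[dict], dict], request: dict, currency: str = "USD"
) -> tuple:
    """Hypothetical helper: return (price, source), or (None, None) if all are empty."""
    for source in (None, *FALLBACK_SOURCES):
        # The first attempt omits apiSource so the default source is used.
        attempt = dict(request) if source is None else {**request, "apiSource": source}
        price = (fetch_prices(attempt) or {}).get(currency.lower())
        if price is not None:
            return price, source or "default"
    return None, None
```

Returning the source lets you tell the user where each price came from.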

### G.2 — Bulk fiat value edit

Override fiat unit prices for an asset across a date range. Useful for fixing
`missing_fiat` issues or correcting OTC prices.

**Always confirm parameters with the user before executing** — this writes
fiat values to potentially many sub-transactions.

```graphql
mutation BulkFiatEdit(
  $assetClassId: Int!,
  $currency: Currency!,
  $startDate: Date!,
  $endDate: Date!,
  $unitPrice: Float!,
  $updateExistingFiat: Boolean
) {
  bulkFiatEdit(
    assetClassId: $assetClassId,
    currency: $currency,
    startDate: $startDate,
    endDate: $endDate,
    unitPrice: $unitPrice,
    updateExistingFiat: $updateExistingFiat
  ) {
    success
    message
  }
}
```

Variables example:
```json
{
  "assetClassId": 42,
  "currency": "USD",
  "startDate": "2024-01-01",
  "endDate": "2024-01-31",
  "unitPrice": 1.0,
  "updateExistingFiat": false
}
```

- `updateExistingFiat: false` (default) — only fills in missing fiat values.
- `updateExistingFiat: true` — overwrites all fiat values in the range.

To find the `assetClassId`, query `assetClass` by symbol first.

When applying prices from G.1, use the looked-up unit price and set both
`startDate` and `endDate` to the transaction date, so the price is not written
to transactions on other days.

After bulk fiat edits, suggest the user trigger a cost basis recalculation (Section D).
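
A sketch of building same-day variables from a G.1 price. The helper name is
hypothetical.

```python
from datetime import datetime


def same_day_fiat_edit(
    asset_class_id: str, timestamp: str, unit_price: float, currency: str = "USD"
) -> dict:
    """Hypothetical helper: `bulkFiatEdit` variables limited to one day."""
    moment = datetime.fromisoformat(timestamp.replace("Z", "+00:00"))
    day = moment.date().isoformat()
    return {
        "assetClassId": int(asset_class_id),  # Int here, string in G.1 requests
        "currency": currency,
        "startDate": day,
        "endDate": day,
        "unitPrice": float(unit_price),
        "updateExistingFiat": False,  # fill gaps only
    }
```

One edit sets one price per asset for the whole range. If two missing-fiat
transactions for the same asset fall on the same day with different looked-up
prices, ask the user which price to use.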

---

## H. Reevaluations and impairments

Reevaluations adjust the fair market value (FMV) of inventory lots at a specific
point in time. Impairments are a special case where the FMV drops below cost.
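
To illustrate the difference, here is a rough per-lot estimate with made-up lots.
It assumes a reevaluation moves every lot to the new price while an impairment only
writes down lots that cost more than it. This is not the TRES engine; treat
`revaluedCostAdjustment` as the real figure. The function name is hypothetical.

```python
from decimal import Decimal


def estimate_adjustment(lots, new_unit_price, is_impairment):
    """Hypothetical helper. `lots` is (quantity, unit_cost) pairs."""
    total = Decimal(0)
    for qty, unit_cost in lots:
        delta = qty * (new_unit_price - unit_cost)
        # Assumption: an impairment never writes a lot up.
        total += min(delta, Decimal(0)) if is_impairment else delta
    return total


# Illustrative data: 2 units bought at 40,000 and 1 unit bought at 50,000.
lots = [(Decimal(2), Decimal(40000)), (Decimal(1), Decimal(50000))]
mark_to_market = estimate_adjustment(lots, Decimal(45000), is_impairment=False)
write_down = estimate_adjustment(lots, Decimal(45000), is_impairment=True)
```

At 45,000 the reevaluation nets to 5,000 (10,000 up, 5,000 down), while the
impairment gives -5,000.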

### H.1 — List reevaluations

```graphql
query GetReevaluations($limit: Int, $offset: Int, $assetClassId_In: [ID]) {
  reevaluation(
    limit: $limit,
    offset: $offset,
    assetClassId_In: $assetClassId_In,
    ordering: "-timestamp"
  ) {
    totalCount
    results {
      id
      timestamp
      unitPrice
      currency
      isImpairment
      assetClass {
        id
        symbol
      }
      appliedCostBasis {
        id
        totalCost
        revaluedCostAdjustment
        internalAccount {
          id
          name
        }
      }
    }
  }
}
```

### H.2 — Create reevaluation

**Always confirm with the user before executing.**

```graphql
mutation CreateReevaluation($reevaluations: [ReevaluationObjectType]!) {
  createReevaluation(reevaluations: $reevaluations) {
    reevaluationIds
  }
}
```

Variables example:
```json
{
  "reevaluations": [
    {
      "unitPrice": "45000.00",
      "timestamp": "2024-12-31T23:59:59Z",
      "assetClassId": 1,
      "currency": "USD",
      "isImpairment": false
    }
  ]
}
```

- `isImpairment: false` — standard reevaluation (mark-to-market).
- `isImpairment: true` — impairment write-down.

Creating a reevaluation also creates a manual transaction to represent the
adjustment in the ledger. Inform the user of this side effect.

After creating, suggest triggering cost basis recalculation (Section D).

### H.3: Update reevaluation

**Always confirm with the user before executing.**

```graphql
mutation UpdateReevaluation(
  $reevaluationId: Int!,
  $unitPrice: Decimal!,
  $timestamp: DateTime!,
  $assetClassId: Int!,
  $currency: Currency!
) {
  updateReevaluation(
    reevaluationId: $reevaluationId,
    unitPrice: $unitPrice,
    timestamp: $timestamp,
    assetClassId: $assetClassId,
    currency: $currency
  ) {
    status
  }
}
```

### H.4 — Delete reevaluation

```graphql
mutation DeleteReevaluation($reevaluationId: Int!) {
  deleteReevaluation(reevaluationId: $reevaluationId) {
    status
  }
}
```

Deleting a reevaluation also removes the associated manual transaction from the
ledger. Inform the user of this side effect and confirm before executing.

---

## I. Spec-ID rules (specific lot disposal)

Spec-ID rules let the user specify exactly which acquisition lot to use when
disposing of an asset — overriding the default strategy (e.g. FIFO) for
specific transactions.

### I.1 — View spec-ID rules

```graphql
query CostBasisSpecIdRules(
  $limit: Int,
  $offset: Int,
  $outflowSubTransaction_In: [String]
) {
  costBasisSpecIdRule(
    limit: $limit,
    offset: $offset,
    outflowSubTransaction_In: $outflowSubTransaction_In
  ) {
    totalCount
    results {
      id
      outflowSubTransaction {
        id
        amount
        timestamp
        asset { symbol }
        belongsTo { name }
      }
      disposedLotSubTransaction {
        id
        amount
        timestamp
      }
      amountToDispose
      priority
    }
  }
}
```

### I.2 — Set spec-ID rules

**Always confirm with the user before executing.** This replaces all existing
rules for the given outflow sub-transaction.

```graphql
mutation SetSpecIdRules(
  $subTransactionId: ID!,
  $specIdRules: [SpecIdRuleInput]!
) {
  setSpecIdRules(
    subTransactionId: $subTransactionId,
    specIdRules: $specIdRules
  ) {
    success
  }
}
```

Variables example:
```json
{
  "subTransactionId": "12345",
  "specIdRules": [
    {
      "disposedLotSubTransactionId": "67890",
      "amount": 1.5,
      "priority": 1
    },
    {
      "disposedLotSubTransactionId": "67891",
      "amount": 0.5,
      "priority": 2
    }
  ]
}
```

- `subTransactionId` — the outflow (disposal) sub-transaction
- `disposedLotSubTransactionId` — the inflow (acquisition) sub-transaction to use as the cost lot
- `amount` — how much of that lot to dispose
- `priority` — processing order (1 = first)

After setting rules, suggest triggering cost basis recalculation (Section D).
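
Because the mutation replaces all rules for the outflow, adding one rule means
resending the others. This sketch maps I.1 results to the input shape
(`amountToDispose` becomes `amount`). The helper name is hypothetical.

```python
def merged_spec_id_variables(sub_tx_id, existing, new_rule):
    """Hypothetical helper. `existing` is the I.1 results for this outflow."""
    lot_key = "disposedLotSubTransactionId"
    rules = [
        {
            lot_key: r["disposedLotSubTransaction"]["id"],
            "amount": float(r["amountToDispose"]),
            "priority": r["priority"],
        }
        for r in existing
    ]
    # A new rule for the same lot replaces the old one.
    rules = [r for r in rules if r[lot_key] != new_rule[lot_key]] + [new_rule]
    rules.sort(key=lambda r: r["priority"])
    return {"subTransactionId": sub_tx_id, "specIdRules": rules}
```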

### I.3 — Delete spec-ID rules

```graphql
mutation DeleteSpecIdRules($subTransactionId: ID!) {
  deleteSpecIdRules(subTransactionId: $subTransactionId) {
    success
  }
}
```

---

## J. Full inventory configuration

By default, TRES trims old inventory lots to reduce storage. For specific
transactions where the user needs the complete inventory queue visible, toggle
full inventory saving.

```graphql
mutation SetFullCostBasisInventoryConfiguration(
  $subTransactionId: ID,
  $enableFullInventory: Boolean
) {
  setFullCostBasisInventoryConfiguration(
    subTransactionId: $subTransactionId,
    enableFullInventory: $enableFullInventory
  ) {
    success
  }
}
```

**Always confirm with the user before executing.** This mutation deletes existing
cost basis records for the affected asset and triggers a recalculation automatically.

---

## K. Export cost basis reports

TRES offers several cost basis report types, exported through `organizationBalance`.
First, list the available exports with the `availableReportTypes` query:

```graphql
query AvailableReports {
  availableReportTypes {
    name
    exportType
    entitiesType
    llmDescription
  }
}
```

Cost-basis-related report types include:
- `COST_BASIS_STACK_PER_ACCOUNT` — Inventory lots grouped by wallet
- `COST_BASIS_STACK_PER_ASSET` — Inventory lots grouped by asset
- `COST_BASIS_INVENTORY` — Full inventory detail
- `COST_BASIS_ROLL_FORWARD` — Period-over-period roll forward
- `REEVALUATION` — Reevaluation records

To export, use `organizationBalance` with export parameters:
```graphql
query ExportCostBasisReport(
  $exportName: String,
  $exportFormat: String,
  $currency: String,
  $outputFormat: ReportOutputFormat
) {
  organizationBalance(
    exportName: $exportName,
    exportFormat: $exportFormat,
    currency: $currency,
    outputFormat: $outputFormat
  ) {
    totalCount
  }
}
```

Variables example:
```json
{
  "exportName": "Cost Basis Stack Per Asset - April 2024",
  "exportFormat": "COST_BASIS_STACK_PER_ASSET",
  "currency": "usd",
  "outputFormat": "XLSX"
}
```

Then poll the `report` query until the new report's `status` is `DONE`, and provide the download link:

```graphql
query Reports($limit: Int, $offset: Int) {
  report(limit: $limit, offset: $offset, ordering: "-created_at") {
    totalCount
    results {
      id
      name
      status
      downloadUrl
      createdAt
    }
  }
}
```

**Critical**: Do NOT present the download link while status is `IN_PROGRESS` —
the file has not been written to S3 yet and the link will return a NoSuchKey
error. Poll every ~10 seconds until status = `"DONE"`, then present the
`downloadUrl` to the user.
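
The `report` query also returns older reports, so each poll has to pick out the
right one. A sketch that matches the report's `name` to the `exportName` sent in
the export; the helper name is hypothetical.

```python
from typing import Optional


def ready_download_url(results: list, export_name: str) -> Optional[str]:
    """Hypothetical helper: the URL once the newest matching report is DONE."""
    for report in results:  # ordering "-created_at" puts the newest first
        if report["name"] == export_name:
            return report["downloadUrl"] if report["status"] == "DONE" else None
    raise LookupError(f"no report row named {export_name}")  # silent failure
```

Keep polling while this returns `None`. No matching row means a silent failure, not
a report in progress. A unique `exportName` avoids matching an older report.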

---

## Guardrails

- **Confirm before writes**: Always confirm with the user before executing any
  mutation (strategy change, reevaluation, spec-ID rules, bulk fiat edit, trigger calc).
  The one exception is the first-time run in Step 3 (`ITEM_NOT_FOUND`).
- **Recalculation reminder**: After any configuration change (strategy, reevaluation,
  spec-ID, fiat edit), remind the user that cost basis needs to be recalculated for
  changes to take effect.
- **Locked periods**: If a mutation fails with a "locked period" error, inform the
  user that the timestamp falls within a locked accounting period and they may need
  to unlock it first.
- **Status check before trigger**: Before triggering a recalculation, check the
  current status — if already `IN_PROGRESS`, let the user know it's still running.
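
The first three guardrails can be sketched as one wrapper around a configuration
change. `confirm`, `run`, and the returned labels are hypothetical, and the
`run` helper raises `RuntimeError` with the error text when the mutation fails.

```python
from typing import Callable


def guarded_mutation(
    summary: str, confirm: Callable[[str], bool], run: Callable[[], object]
) -> str:
    """Hypothetical helper: confirm, run, then report what to tell the user."""
    if not confirm(summary):
        return "cancelled"
    try:
        run()
    except RuntimeError as err:
        # The "locked period" error from the guardrails above.
        if "locked period" in str(err).lower():
            return "locked_period"
        raise
    return "remind_recalculate"
```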

---

## Limitations — not available via MCP

The following cost basis features exist in the backend but are NOT exposed through
the MCP GraphQL API, so this skill cannot perform them:

1. **Per-wallet reallocation flow** — The two-phase reallocation process
   (unified inventory → per-wallet split) is an internal backend operation
   triggered by org settings, not directly callable via API.

2. **Viewing raw inventory queue details** — The `assetRunningQueueFifo` field
   is available on `FifoCostBasisQuery` but returns large JSON blobs. The queue
   data is best viewed through the TRES dashboard or via exported reports
   (`COST_BASIS_STACK_PER_ACCOUNT` / `COST_BASIS_STACK_PER_ASSET`).

3. **Short position / loan queue management** — Short position tracking (loan
   queue) is configured at the org-settings level and computed automatically.
   There is no direct API to view or manipulate the loan queue.

4. **Cost basis calculation internals** — The actual calculation engine
   (`CostBasisCalculator`, `CostBasisManager`) runs server-side. This skill can
   trigger it and read results, but cannot control the internal calculation flow,
   caching, or S3 queue persistence.

5. **Internal transfer cost basis mapping** — How cost basis is carried over
   between wallets in internal transfers is automatic and not configurable
   per-transaction via the API.

For any of these, direct the user to the TRES Finance dashboard or suggest
exporting the relevant cost basis report for offline analysis.
