---
name: tres-data-collection-commit
description: >
  Trigger on-chain data collection (a "Commit") in Tres Finance for wallets that
  have already been onboarded. Use this skill whenever the user wants to collect
  data, pull balances, sync wallets, refresh on-chain data, run a commit, trigger
  a commit, or "collect" anything in Tres. This is the second step of the Tres
  onboarding flow — it sits between wallet upload (tres-wallets-upload) and balance
  validation (tres-asset-balance-validation). Always trigger this skill for any
  request that mentions "commit", "collect", "data collection", "pull data",
  "fetch on-chain data", "sync wallets", "refresh balances", or anytime the user
  just finished uploading wallets and is ready to bring in their on-chain data.
compatibility: "Requires TRES Finance MCP connected (https://ai.tres.finance/mcp)"
---

# Tres Finance — Data Collection (Commit)

## Overview

A Commit pulls on-chain data into Tres Finance for the wallets already
onboarded to the org. It runs the platform's data-collection pipeline for each
wallet in one of two modes:

- **Full data collection** — collects the full transaction history *and* current
  balances. Used for a complete onboarding or historical backfill.
- **Balances only** — collects only the current asset balances (no transactions).
  Much faster; useful when the user just wants an up-to-date snapshot or is
  preparing for a quick balance validation.

This skill is the **second step** of the customer onboarding flow:

1. **Upload wallets** (`tres-wallets-upload`) — register the wallets in Tres.
2. **Collect data (this skill)** — run the commit so Tres actually fetches the
   on-chain state.
3. **Validate balances** (`tres-asset-balance-validation`) — cross-check the
   collected balances against DeBank.

## When to Use

Trigger this skill whenever the user wants to:

- Run a commit / trigger a commit / kick off data collection
- Collect on-chain data into Tres
- Pull balances or transactions for their wallets
- Sync wallets that were just added
- Refresh Tres data after adding new wallets

**Example phrases that must trigger this skill:**

- *"Run the commit"* / *"Trigger the commit"*
- *"Collect the data for my wallets"*
- *"Pull balances for everything"*
- *"I just added wallets — now collect the data"*
- *"Sync my wallets"*
- *"Start the data collection"*

---

## Prerequisites

| Requirement | Details |
|---|---|
| TRES Finance MCP connected | The TRES MCP tools (`get_viewer`, `execute`, `build_query`, `introspect`) must be available |
| Authenticated org | `get_viewer` must succeed and return an `orgName` |
| At least one wallet onboarded | If there are no wallets, the commit has nothing to collect; point the user to `tres-wallets-upload` first |

---

## Process Overview

Follow these steps in order. Do **not** skip the user-selection steps — the
whole point of this skill is to capture the user's collection intent before
firing the mutation.

### Step 1 — Confirm authentication

Call `get_viewer` to verify the user is authenticated to Tres and note the
`orgName`. Mention it in the confirmation summary later so the user knows which
org the commit will run against.

If `get_viewer` fails: tell the user the TRES MCP is not connected and ask them
to connect it before continuing.
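
A minimal sketch of this check, using a hypothetical `get_viewer` callable
that wraps the MCP tool, raises on failure, and returns a dict holding the
`orgName`. `require_org` and
`NotConnectedError` are illustrative names.

```python
from typing import Callable


class NotConnectedError(RuntimeError):
    """Hypothetical error: the TRES MCP is missing or unauthenticated."""


def require_org(get_viewer: Callable[[], dict]) -> str:
    """Hypothetical helper: return the org name or raise NotConnectedError."""
    try:
        viewer = get_viewer()
    except Exception as exc:  # any tool failure means "stop and ask to connect"
        raise NotConnectedError("TRES MCP is not connected") from exc
    org = viewer.get("orgName")
    if not org:
        raise NotConnectedError("get_viewer returned no orgName")
    return org
```

A response without `orgName` is treated as a failure too, since the
prerequisites require both a successful call and an org name.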

### Step 2 — Ask: full data or balances only?

This is the core choice of the skill. Ask the user **exactly** this (using the
`AskUserQuestion` tool if available, otherwise plain text):

> **What do you want to collect?**
>
> 1. **Full data collection** — collects all transactions and current balances.
>    Slower, but produces a complete ledger. Use this for first-time onboarding
>    or historical backfill.
> 2. **Balances only** — collects only current balances, no transactions. Fast.
>    Use this when you just want an up-to-date balance snapshot (for example,
>    before running balance validation).

Map the answer to the GraphQL parameter `balancesOnly`:

| User choice | `balancesOnly` |
|---|---|
| Full data collection | `false` |
| Balances only | `true` |

If the user is unsure, recommend **Full data collection** for first-time
onboarding: balances-only mode skips transactions, so the ledger stays empty
even after the commit succeeds.
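
A minimal sketch of this mapping. The helper name `parse_mode` and the accepted
phrases are assumptions for illustration; the point is that an unclear reply
maps to "ask again" rather than to a silent default.

```python
from typing import Optional

# Assumed phrase lists (illustrative, not exhaustive).
FULL_REPLIES = {"1", "full", "full data", "full data collection"}
BALANCES_REPLIES = {"2", "balances", "balances only"}


def parse_mode(reply: str) -> Optional[bool]:
    """Hypothetical helper: return balancesOnly, or None if unclear."""
    text = reply.strip().lower().rstrip(".!")
    if text in FULL_REPLIES:
        return False  # balancesOnly: false
    if text in BALANCES_REPLIES:
        return True  # balancesOnly: true
    return None  # recommend full collection and ask again


print(parse_mode("Full."))  # False
print(parse_mode("not sure"))  # None
```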

### Step 3 — Ask: all wallets, or specific wallets?

Ask the user whether the commit should run on every wallet or a subset:

> **Which wallets should I collect data for?**
>
> 1. **All wallets** — run the commit across every wallet in the org.
> 2. **Specific wallets** — only collect data for wallets I pick.

If the user chooses **All wallets**: set `internalAccountIds = null` (omit the
field in the mutation variables, or pass `null`).

If the user chooses **Specific wallets**:

1. Fetch the list of wallets from Tres so the user can pick from real options:
   ```graphql
   query ListWalletsForCommit {
     internalAccount {
       totalCount
       results {
         id
         name
         identifier
         parentPlatform
       }
     }
   }
   ```
2. Present the wallets as a numbered plain-text list (name + short address +
   platform). If there are more than ~25 wallets, show the first 25 and tell
   the user they can reply with wallet names, addresses, or IDs to narrow down.
3. Let the user respond conversationally ("the three Ethereum ones", "Treasury
   Hot and Cold Storage", "IDs 123, 456, 789", etc.). Resolve their response to
   a list of internal account `id` values. Never call the mutation with an
   unresolved name — always resolve to IDs first.
4. If you cannot confidently resolve a wallet the user named, ask them to
   clarify instead of guessing.
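
The resolve-or-ask rule above can be sketched as follows, assuming the reply has
already been split into individual terms and that `wallets` is the `results`
list from the query. The helper `resolve_wallets`, the exact-match strategy, and
the sample records are assumptions; descriptive replies such as "the three
Ethereum ones" would need a separate filter on `parentPlatform`.

```python
def resolve_wallets(terms: list, wallets: list) -> tuple:
    """Hypothetical helper: return (resolved IDs, terms needing clarification)."""
    ids, unresolved = [], []
    for term in terms:
        needle = term.strip().lower()
        # Assumption: case-insensitive exact match on id, name, or identifier.
        matches = [
            w for w in wallets
            if needle in (str(w["id"]).lower(), w["name"].lower(),
                          w["identifier"].lower())
        ]
        if len(matches) != 1:
            unresolved.append(term)  # zero or several matches: ask the user
        elif matches[0]["id"] not in ids:
            ids.append(matches[0]["id"])  # skip wallets named twice
    return ids, unresolved


# Hypothetical sample records.
sample = [
    {"id": "123", "name": "Treasury Hot", "identifier": "0xaaa"},
    {"id": "456", "name": "Cold Storage", "identifier": "0xbbb"},
]
print(resolve_wallets(["treasury hot", "456", "Ops"], sample))
# (['123', '456'], ['Ops'])
```

Proceed to the confirmation step only when the unresolved list is empty.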

### Step 4 — Confirm before firing the mutation

Show a short plain-text summary of exactly what is about to happen and ask for
explicit confirmation. Example:

```
About to trigger a Commit in Tres Finance:

  Org:       Acme Labs
  Mode:      Full data collection (transactions + balances)
  Wallets:   All wallets in the org

Shall I run it now?
```

Or, for a scoped run:

```
About to trigger a Commit in Tres Finance:

  Org:       Acme Labs
  Mode:      Balances only
  Wallets:   3 selected
             - Treasury Hot (0x1887...3Cdd, ETHEREUM)
             - Cold Storage (bc1q...xyz, BITCOIN)
             - Ops Main (0x89Ba...92a8, POLYGON)

Shall I run it now?
```

Wait for a clearly affirmative reply (e.g., `yes`, `confirm`, `go`, `go ahead`).
Treat anything else as "not yet" and ask what to change.
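
A minimal sketch of building the summary and gating on the reply. The helper
names, the address-shortening rule (first 6 and last 4 characters), and the set
of accepted replies are assumptions; wallet fields come from the Step 3 query.

```python
from typing import Optional

# Assumed set of replies that count as explicit confirmation.
AFFIRMATIVE = {"yes", "confirm", "go", "go ahead"}


def short_address(address: str) -> str:
    """Hypothetical helper: abbreviate long addresses for display."""
    return address if len(address) <= 13 else f"{address[:6]}...{address[-4:]}"


def format_summary(org: str, balances_only: bool, wallets: Optional[list]) -> str:
    """Hypothetical helper: wallets=None means every wallet in the org."""
    mode = ("Balances only" if balances_only
            else "Full data collection (transactions + balances)")
    lines = ["About to trigger a Commit in Tres Finance:", "",
             f"  Org:       {org}", f"  Mode:      {mode}"]
    if wallets is None:
        lines.append("  Wallets:   All wallets in the org")
    else:
        lines.append(f"  Wallets:   {len(wallets)} selected")
        for w in wallets:
            addr = short_address(w["identifier"])
            lines.append(f"             - {w['name']} ({addr}, {w['parentPlatform']})")
    lines += ["", "Shall I run it now?"]
    return "\n".join(lines)


def is_confirmed(reply: str) -> bool:
    """Hypothetical helper: only an exact affirmative reply passes."""
    return reply.strip().lower().rstrip(".!") in AFFIRMATIVE
```

Exact matching errs on the safe side: a reply like "yes, but only Ethereum" is
treated as a change request.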

### Step 5 — Trigger the commit

Run the `triggerCommit` mutation via the TRES MCP `execute` tool:

```graphql
mutation TriggerCommit(
  $balancesOnly: Boolean
  $internalAccountIds: [ID]
) {
  triggerCommit(
    balancesOnly: $balancesOnly
    internalAccountIds: $internalAccountIds
  ) {
    status
    message
    commitId
  }
}
```

Variable mapping:

| Variable | Value |
|---|---|
| `balancesOnly` | `true` (balances only) or `false` (full data) from Step 2 |
| `internalAccountIds` | `null` for all wallets, or an array of wallet IDs from Step 3 |

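Do not pass `fromDate`, `toDate`, or `commitId` unless the user specifically
asked for a date range or a retry of a specific commit; otherwise let Tres pick
the defaults. The mutation above does not declare these variables, so when one
is needed, confirm its type with `introspect` and add it to both the variable
list and the `triggerCommit` arguments.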

> All variable keys must be **camelCase** (e.g. `balancesOnly`,
> `internalAccountIds`). The TRES GraphQL API rejects snake_case.
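
A minimal sketch of building the variables payload. The helper
`build_variables` is hypothetical, and rejecting an empty ID list is a defensive
assumption, since this skill does not document how the API treats `[]`.

```python
import json
from typing import Optional


def build_variables(balances_only: bool, wallet_ids: Optional[list] = None) -> dict:
    """Hypothetical helper: camelCase variables for the TriggerCommit mutation."""
    variables = {"balancesOnly": balances_only}
    if wallet_ids is not None:  # None means all wallets, so the key is omitted
        if not wallet_ids:
            # Assumption: an empty selection is a mistake, not "all wallets".
            raise ValueError("No wallets selected")
        # GraphQL ID inputs accept strings.
        variables["internalAccountIds"] = [str(i) for i in wallet_ids]
    return variables


print(json.dumps(build_variables(False)))
# {"balancesOnly": false}
print(json.dumps(build_variables(True, [123, 456])))
# {"balancesOnly": true, "internalAccountIds": ["123", "456"]}
```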

### Step 6 — Report the result

The mutation returns three fields:

- `status` — a **Boolean**. `true` = the commit was accepted and enqueued;
  `false` = the trigger itself failed.
- `message` — a short human-readable string (e.g., `"Commit triggered"`).
  Show it verbatim.
- `commitId` — a UUID for this run; show it so the user can reference the job
  later (and so you can pass it to a future status-check tool).

Example response to the user when `status == true`:

```
✅ Commit triggered successfully.

  Status:    true
  Message:   Commit triggered
  Commit ID: c93a6d31-2f98-4eae-859f-80b010048fbd

Data collection is now running in the background. You will typically see
balances appear within a few minutes; full data collection can take longer
depending on history length and the number of wallets.
```

If `status == false`, the trigger failed. Show the `message` verbatim and offer
next steps: re-run the commit, check the wallet configuration, or contact
support if the message does not explain the error.
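
A minimal sketch covering both branches, assuming `result` is the
`triggerCommit` object with the three fields listed above. The helper
`format_result` and the failure wording are illustrative assumptions.

```python
def format_result(result: dict) -> str:
    """Hypothetical helper: render the triggerCommit payload for the user."""
    # status is a Boolean, so compare against True rather than a string.
    if result.get("status") is not True:
        # Assumed wording; only the message itself must be verbatim.
        return (
            "Commit trigger failed.\n\n"
            f"  Message: {result.get('message')}\n\n"
            "Options: re-run, check wallet configuration, or contact support."
        )
    return (
        "✅ Commit triggered successfully.\n\n"
        "  Status:    true\n"
        f"  Message:   {result['message']}\n"
        f"  Commit ID: {result['commitId']}"
    )
```

A missing or `null` status falls into the failure branch, so the user is not
told a job was enqueued without a positive signal.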

### Step 7 — Point to the next onboarding step

As the final part of the response (after the success/error report), remind the
user that Commit is step 2 of the onboarding flow and the next step is balance
validation. Word it so it is clearly a suggestion, not an automatic action:

> **Next step in onboarding:** once the commit has finished collecting your
> current balances, the next thing to do is validate them against DeBank. Just
> say *"validate my balances"* and I'll run the Balance Validation skill for
> you.

Do **not** auto-trigger the validation skill — the user must opt in, because
the commit runs asynchronously and the data may not be ready immediately.

---

## Important Notes

- **Async execution.** `triggerCommit` enqueues the job; it does not block on
  completion. The returned `commitId` lets the user (or another skill) check
  status later.
- **Balances only ≠ no writes.** Even in balances-only mode, Tres updates the
  per-wallet balance snapshots. It only skips transaction ingestion.
- **No wallets uploaded yet?** If the user triggers this skill before onboarding
  any wallets, `internalAccount` will return `totalCount: 0`. Tell the user
  they need to add wallets first (point to `tres-wallets-upload`) and stop.
- **Partial failures.** It is possible for the commit to succeed for some
  wallets and fail for others. The top-level `status` and `message` give the
  summary; deeper diagnostics live in the TRES UI under Data Collection logs.
- **Idempotency.** Re-running a commit on the same wallet is safe — Tres
  deduplicates transactions by on-chain identifier.
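
The "no wallets uploaded yet" guard can be sketched with a count-only query,
assuming a hypothetical `execute` callable that wraps the MCP `execute` tool and
returns the GraphQL `data` object. The helper `has_wallets` is illustrative.

```python
from typing import Callable

# Requests only the count, using fields from the Step 3 query.
COUNT_QUERY = "query { internalAccount { totalCount } }"


def has_wallets(execute: Callable[[str], dict]) -> bool:
    """Hypothetical helper: False means stop and point to tres-wallets-upload."""
    # Assumption: execute(query) returns the GraphQL `data` object directly.
    data = execute(COUNT_QUERY)
    return data["internalAccount"]["totalCount"] > 0


# Stubbed call standing in for an org with no wallets.
print(has_wallets(lambda q: {"internalAccount": {"totalCount": 0}}))  # False
```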

---

## Error Handling

| Situation | Response |
|---|---|
| `get_viewer` fails | Tell the user the TRES MCP is not connected; stop. |
| `internalAccount.totalCount == 0` | Tell the user there are no wallets to commit; point to the `tres-wallets-upload` skill; stop. |
| Mutation returns `status == false` | Show the raw `status` and `message`; offer to retry or investigate. |
| User provides wallet names that can't be resolved | Ask for clarification instead of guessing; never send unresolved names to the mutation. |
| User asks for a date range | Accept `fromDate` / `toDate` as ISO 8601 UTC and pass them through; confirm the range in the summary before firing. |
| User asks to cancel a running commit | Out of scope for this skill. Mention that `killCommits` exists and offer to hand off to another skill or the TRES UI. |
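
For the date-range row, a minimal sketch of normalizing user input to ISO 8601
UTC. The helper names and treating zone-less input as
UTC are assumptions; check the expected argument types with `introspect`.

```python
from datetime import datetime, timezone


def to_utc(value: str) -> datetime:
    """Hypothetical helper: parse an ISO 8601 date or datetime into UTC."""
    parsed = datetime.fromisoformat(value.replace("Z", "+00:00"))
    if parsed.tzinfo is None:
        # Assumption: input without an offset is already UTC.
        parsed = parsed.replace(tzinfo=timezone.utc)
    return parsed.astimezone(timezone.utc)


def date_range_variables(from_date: str, to_date: str) -> dict:
    """Hypothetical helper: validated fromDate / toDate variables."""
    start, end = to_utc(from_date), to_utc(to_date)
    if start > end:
        raise ValueError("fromDate must not be after toDate")
    fmt = "%Y-%m-%dT%H:%M:%S+00:00"  # ISO 8601 with timezone
    return {"fromDate": start.strftime(fmt), "toDate": end.strftime(fmt)}


print(date_range_variables("2024-01-01", "2024-03-01T02:00:00+02:00"))
# {'fromDate': '2024-01-01T00:00:00+00:00', 'toDate': '2024-03-01T00:00:00+00:00'}
```

A date without a time resolves to midnight at the start of that day, so show
the normalized range in the summary for the user to confirm.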

---

## Examples

**Example 1 — First-time onboarding, all wallets, full data:**

```
User: I just uploaded my wallets. Collect the data.

Claude: [runs get_viewer → "Acme Labs"]
        What do you want to collect?
          1. Full data collection (transactions + balances)
          2. Balances only

User: Full.

Claude: Which wallets?
          1. All wallets
          2. Specific wallets

User: All.

Claude: About to trigger a Commit in Tres Finance:
          Org:     Acme Labs
          Mode:    Full data collection
          Wallets: All wallets in the org
        Shall I run it now?

User: Yes.

Claude: [runs triggerCommit(balancesOnly: false)]
        ✅ Commit triggered successfully.
          Status:    SUCCESS
          Message:   Commit enqueued for 12 wallets.
          Commit ID: 9f2e5c4a-...
        Next step: once collection finishes, run balance validation.
```

**Future enhancement (not implemented in v1):**

A natural follow-up is to optionally **wait** inside this skill until the
commit completes (poll `internalAccount.status` until every targeted wallet is
back to `READY` and `lastSyncedAt` is newer than the trigger time), then notify
the user that they can safely run the balance validation skill. The v1 design
intentionally exits after triggering: full-data commits can take a long time,
and synchronous polling would block the chat for the whole run. The
complementary change is a guard inside `tres-asset-balance-validation` that
warns or refuses to run while a commit is in progress.
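
A minimal sketch of that polling idea with a timeout, not part of v1. It assumes
a hypothetical `fetch_wallets` callable returning `status` and `lastSyncedAt`
for the targeted wallets, with `lastSyncedAt` already converted by that callable
to a timezone-aware `datetime`. The helper names, timeout, and interval are also assumptions.

```python
import time
from datetime import datetime
from typing import Callable


def all_synced(wallets: list, triggered_at: datetime) -> bool:
    """Hypothetical helper: every wallet is READY and synced after the trigger."""
    def synced(wallet: dict) -> bool:
        last = wallet.get("lastSyncedAt")
        if wallet.get("status") != "READY" or not last:
            return False
        return last > triggered_at

    return bool(wallets) and all(synced(w) for w in wallets)


def wait_for_commit(fetch_wallets: Callable[[], list], triggered_at: datetime,
                    timeout_s: float = 600, interval_s: float = 30) -> bool:
    """Hypothetical helper: True when synced, False when the timeout is reached.

    triggered_at must be timezone-aware. Default durations are assumptions.
    """
    deadline = time.monotonic() + timeout_s
    while True:
        if all_synced(fetch_wallets(), triggered_at):
            return True
        if time.monotonic() + interval_s >= deadline:
            return False  # stop rather than sleep past the deadline
        time.sleep(interval_s)
```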

---

**Example 2 — Quick balance refresh for two wallets:**

```
User: Can you just pull balances for my Ethereum treasury wallets?

Claude: [runs get_viewer]
        What do you want to collect?
          1. Full data collection
          2. Balances only  ← fits "just pull balances"

User: Balances only.

Claude: Which wallets?
          1. All wallets
          2. Specific wallets

User: Specific — Treasury Hot and Treasury Cold.

Claude: [queries internalAccount, resolves the two wallets by name]
        About to trigger a Commit in Tres Finance:
          Org:     Acme Labs
          Mode:    Balances only
          Wallets: 2 selected
                   - Treasury Hot (0x1887...3Cdd, ETHEREUM)
                   - Treasury Cold (0x89Ba...92a8, ETHEREUM)
        Shall I run it now?

User: Go.

Claude: [runs triggerCommit(balancesOnly: true, internalAccountIds: [...])]
        ✅ Commit triggered. Commit ID: ...
        Next step: once collection finishes, run balance validation.
```
