---
name: tres-export-3rd-party-contacts
description: "Extract all 3rd-party (non-owned) addresses from a TRES Finance environment and export them as an XLSX workbook to help users build their contacts list. Use this skill whenever the user wants to export, list, or identify 3rd-party addresses, counterparties, or external addresses from their transactions — even if they don't say 'contacts'. Also trigger when the user asks to prepare a contacts import file, find unknown addresses, or build an address book from transaction history. Do NOT trigger for viewing existing contacts or searching the address book — only for extracting NEW 3rd-party addresses from transaction data."
---

# TRES Finance — Export 3rd-Party Addresses as Contacts Workbook

## Goal

Fetch all **unidentified** external addresses from the user's TRES environment using the `accountTxsSummary` query (the same data source that powers the "Unidentified Addresses" tab in the TRES UI), deduplicate them, enrich them with activity data, and produce an XLSX workbook with two tabs:

1. **Contacts** — the import-ready sheet matching the TRES contacts template. The user fills in names and tags here, then imports this sheet back into TRES.
2. **Address details** — enrichment data (network, tx counts, fiat volumes) to help users identify who each address belongs to.

The workflow gives users a fast way to build their address book: Claude extracts, deduplicates, and enriches the unidentified addresses, and the user just needs to label them.

## MCP Server

All GraphQL calls use the **user-tres-finance** MCP server (`execute` tool).

## Workflow

### Step 1 — Authenticate

Call `get_viewer` (no arguments) to confirm the session is active and note the organization name.

### Step 2 — Fetch unidentified addresses

Use the `accountTxsSummary` query with `identificationState: "UNIDENTIFIED"`. This is the same query the TRES UI uses for the "Unidentified Addresses" tab under Accounts. With the variables below (including `excludeInternalAccounts: true`), it excludes the organization's own wallets and returns only external counterparty addresses that haven't been named yet.

```graphql
query UnidentifiedAddresses($limit: Int, $offset: Int, $identificationState: String, $excludeInternalAccounts: Boolean, $fiatCurrency: String) {
  accountTxsSummary(
    limit: $limit
    offset: $offset
    identificationState: $identificationState
    excludeInternalAccounts: $excludeInternalAccounts
    fiatCurrency: $fiatCurrency
  ) {
    totalCount
    results {
      accountIdentifier
      displayName
      inflowTxCount
      outflowTxCount
      inflowFiatValue
      outflowFiatValue
    }
  }
}
```

Variables:
```json
{
  "limit": 500,
  "offset": 0,
  "identificationState": "UNIDENTIFIED",
  "excludeInternalAccounts": true,
  "fiatCurrency": "usd"
}
```

Paginate through all results: increase `offset` by 500 (the `limit`) after each call, and stop once `offset` reaches or exceeds `totalCount`.
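
A minimal sketch of the pagination loop, assuming a hypothetical `execute(query, variables)` callable that wraps the MCP `execute` tool and returns the GraphQL `data` object as a dict. The function name `fetch_unidentified` is also illustrative.

```python
PAGE_SIZE = 500


def fetch_unidentified(execute, query):
    """Collect every accountTxsSummary row, one page at a time."""
    # Assumption: `execute` is a hypothetical wrapper around the MCP tool
    # that returns the GraphQL `data` object as a dict.
    rows, offset = [], 0
    while True:
        variables = {
            "limit": PAGE_SIZE,
            "offset": offset,
            "identificationState": "UNIDENTIFIED",
            "excludeInternalAccounts": True,
            "fiatCurrency": "usd",
        }
        page = execute(query, variables)["accountTxsSummary"]
        rows.extend(page["results"])
        offset += PAGE_SIZE
        # Stop at totalCount, or early if the server returns an empty page.
        if offset >= page["totalCount"] or not page["results"]:
            return rows
```

The empty-page check avoids extra calls if `totalCount` overstates the rows actually available.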

### Step 3 — Deduplicate and detect network

The `accountTxsSummary` query can return the same address more than once (e.g. different casing variants of the same EVM address, or separate rows for sender vs. receiver context). Deduplicate by **lowercased** `accountIdentifier`:

- Build a dictionary keyed by `accountIdentifier.lower()`
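- For each address, keep the first occurrence's original casing and sum each of `inflowTxCount`, `outflowTxCount`, `inflowFiatValue`, and `outflowFiatValue` separately across duplicates (the "Address details" tab reports inflow and outflow in separate columns)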
- Skip addresses with an empty or null `accountIdentifier`

Sort the deduplicated addresses by total fiat volume (inflow + outflow) descending, so the most active counterparties appear first — these are typically the ones the user will want to label first.
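
The merge and sort can be sketched as follows. It assumes the numeric fields arrive as non-negative numbers, numeric strings, or null; the output keys `address` and `totalFiatValue` are hypothetical names, not API fields.

```python
COUNT_FIELDS = ("inflowTxCount", "outflowTxCount")
FIAT_FIELDS = ("inflowFiatValue", "outflowFiatValue")


def dedupe_and_sort(rows):
    """Merge rows by lowercased address, then sort by total fiat volume."""
    merged = {}
    for row in rows:
        address = row.get("accountIdentifier")
        if not address:  # skip empty or null identifiers
            continue
        # setdefault keeps the casing of the first occurrence.
        # `address` is a hypothetical output key.
        entry = merged.setdefault(
            address.lower(),
            {"address": address, **dict.fromkeys(COUNT_FIELDS + FIAT_FIELDS, 0)},
        )
        # Assumption: values are numbers, numeric strings, or null (counted as 0).
        for field in COUNT_FIELDS:
            entry[field] += int(row.get(field) or 0)
        for field in FIAT_FIELDS:
            entry[field] += float(row.get(field) or 0)

    for entry in merged.values():
        # `totalFiatValue` is a hypothetical output key: inflow + outflow.
        entry["totalFiatValue"] = sum(entry[field] for field in FIAT_FIELDS)
    return sorted(merged.values(), key=lambda e: e["totalFiatValue"], reverse=True)
```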

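**Network detection:** The API does not return a network field, so infer the network from the address format. Apply these rules top to bottom and take the first match. Prefixes are case-sensitive (e.g. `T` for Tron vs. `tz1` for Tezos), so match against the original-case address, not the lowercased deduplication key: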

| Address pattern | Network |
|---|---|
| Starts with `0x` (42 chars, hex) | EVM |
| Starts with `KT1` | Tezos (contract) |
| Starts with `tz1`, `tz2`, `tz3` | Tezos |
| Starts with `T` (34 chars, base58) | Tron |
| Starts with `bc1`, `1`, or `3` (25–62 chars) | Bitcoin |
| Starts with `r` (25–35 chars) | XRP Ledger |
| Starts with `cosmos1` | Cosmos |
| Starts with `osmo1` | Osmosis |
| Starts with `terra1` | Terra |
| Starts with `addr1` or `stake1` | Cardano |
| Starts with `bnb1` | BNB Beacon Chain |
| Starts with `G` (56 chars) | Stellar |
| Starts with `D` or `A` or `L` or `M` or `ltc1` (26–35 chars) | Litecoin/Dogecoin (best guess) |
| None of the above | Unknown |

This is a best-effort heuristic — EVM addresses in particular could belong to Ethereum, Polygon, Arbitrum, Base, Avalanche, BSC, or any other EVM-compatible chain. The label "EVM" is intentionally broad because the address alone can't distinguish which chain it's on.
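
One way to encode the table is an ordered list of regular expressions where the first full match wins. This sketch checks only prefix, length, and (for EVM and Tron) alphabet, with no checksum validation; `detect_network` is an illustrative name.

```python
import re

BASE58 = "[1-9A-HJ-NP-Za-km-z]"  # excludes 0, O, I, and l

# Ordered rules; length quantifiers exclude the characters already in the prefix.
RULES = [
    (r"0x[0-9a-fA-F]{40}", "EVM"),
    (r"KT1.*", "Tezos (contract)"),
    (r"tz[123].*", "Tezos"),
    ("T" + BASE58 + "{33}", "Tron"),
    (r"(?=.{25,62}$)(?:bc1|1|3).*", "Bitcoin"),  # lookahead bounds total length
    (r"r.{24,34}", "XRP Ledger"),
    (r"cosmos1.*", "Cosmos"),
    (r"osmo1.*", "Osmosis"),
    (r"terra1.*", "Terra"),
    (r"(?:addr1|stake1).*", "Cardano"),
    (r"bnb1.*", "BNB Beacon Chain"),
    (r"G.{55}", "Stellar"),
    (r"(?=.{26,35}$)(?:D|A|L|M|ltc1).*", "Litecoin/Dogecoin (best guess)"),
]


def detect_network(address):
    """Return the first matching network label for an original-case address."""
    for pattern, network in RULES:
        if re.fullmatch(pattern, address):
            return network
    return "Unknown"


print(detect_network("0x" + "0" * 40))  # EVM
```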

### Step 4 — Build the XLSX workbook

Use Python with `openpyxl==3.1.5`. If not installed, stop and display:
> "openpyxl is not installed. Please run: `python3 -m venv .venv && .venv/bin/pip install openpyxl==3.1.5`"
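
A small sketch of that check, using a hypothetical `require_module` helper. It tests only whether the package is importable, not whether the installed version is 3.1.5.

```python
import importlib.util
import sys

INSTALL_HINT = (
    "openpyxl is not installed. Please run: "
    "`python3 -m venv .venv && .venv/bin/pip install openpyxl==3.1.5`"
)


def require_module(name="openpyxl"):
    """Hypothetical helper: exit with the install hint if `name` is missing."""
    # find_spec returns None when a top-level module cannot be found.
    if importlib.util.find_spec(name) is None:
        sys.exit(INSTALL_HINT)
```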

#### Tab 1: "Contacts" (import-ready)

This sheet matches the TRES contacts import template exactly:

| Contact Name | Contact Address | Contact Tag |
|---|---|---|
| *(blank)* | 0xABC... | *(blank)* |

- **Contact Name**: leave blank (the user will fill this in)
- **Contact Address**: the address identifier (original casing)
- **Contact Tag**: leave blank (the user will fill this in)
- Sorted by total fiat volume descending (same order as Address details)

#### Tab 2: "Address details" (enrichment)

| Contact Address | Network | Inflow Txs | Outflow Txs | Inflow USD | Outflow USD | Total USD |
|---|---|---|---|---|---|---|
| KT1Xyz... | Tezos (contract) | 6 | 0 | 40,144,631 | 0 | 40,144,631 |
| 0xABC... | EVM | 142 | 38 | 1,240,500 | 890,200 | 2,130,700 |
| TBmxn... | Tron | 23 | 5 | 340,100 | 52,000 | 392,100 |

- Same address order as the Contacts tab (sorted by Total USD descending)
- `Network`: inferred from address format (see Step 3)
- `Inflow Txs` / `Outflow Txs`: from `accountTxsSummary` results
- `Inflow USD` / `Outflow USD`: from `accountTxsSummary` fiat values
- `Total USD`: sum of inflow + outflow fiat values
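
Building both tabs in one pass over a single sorted list keeps their row order identical. A minimal sketch, assuming each deduplicated entry is a dict holding the four `accountTxsSummary` numeric fields plus hypothetical `address` and `network` keys:

```python
CONTACT_HEADERS = ["Contact Name", "Contact Address", "Contact Tag"]
DETAIL_HEADERS = [
    "Contact Address", "Network", "Inflow Txs", "Outflow Txs",
    "Inflow USD", "Outflow USD", "Total USD",
]


def total_usd(entry):
    return entry["inflowFiatValue"] + entry["outflowFiatValue"]


def build_rows(entries):
    """Return (contacts, details) row lists, each starting with its header row."""
    contacts, details = [CONTACT_HEADERS], [DETAIL_HEADERS]
    for entry in sorted(entries, key=total_usd, reverse=True):
        # Assumption: `address` and `network` are hypothetical keys set earlier.
        # None leaves the name and tag cells blank for the user to fill in.
        contacts.append([None, entry["address"], None])
        details.append([
            entry["address"], entry["network"],
            entry["inflowTxCount"], entry["outflowTxCount"],
            entry["inflowFiatValue"], entry["outflowFiatValue"],
            total_usd(entry),
        ])
    return contacts, details
```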

#### Formatting guidelines

- Bold the header row on all tabs
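- Size each column to its longest displayed value for readability (`openpyxl` does not compute widths from cell contents, so set them explicitly)
- Store USD values as numbers with an Excel number format; do not put a `$` prefix in the cells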
- The "Contacts" tab should be the first/active sheet when the file opens, since that's the one the user will work in
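
These guidelines might translate to `openpyxl` as in the sketch below. It assumes each argument is a list of rows whose first row is the header, and that USD values are shown without decimals (`#,##0`); the helper names and the two-character padding are illustrative choices.

```python
USD_FORMAT = "#,##0"  # assumption: thousands separators, no decimals


def display_width(value):
    """Approximate the number of characters a cell shows."""
    if value is None:
        return 0
    if isinstance(value, (int, float)):
        return len(f"{value:,.0f}")
    return len(str(value))


def column_widths(rows, padding=2):
    """Width of each column: its longest value plus a hypothetical padding."""
    return [max(map(display_width, column)) + padding for column in zip(*rows)]


def write_workbook(path, contact_rows, detail_rows):
    # Imported here so a missing-dependency check can run before this point.
    from openpyxl import Workbook
    from openpyxl.styles import Font
    from openpyxl.utils import get_column_letter

    workbook = Workbook()
    contacts = workbook.active  # the default sheet becomes the first tab
    contacts.title = "Contacts"
    details = workbook.create_sheet("Address details")

    for sheet, rows in ((contacts, contact_rows), (details, detail_rows)):
        for row in rows:
            sheet.append(row)
        for cell in sheet[1]:  # bold the header row
            cell.font = Font(bold=True)
        for index, width in enumerate(column_widths(rows), start=1):
            sheet.column_dimensions[get_column_letter(index)].width = width

    # Columns 5 to 7 hold Inflow USD, Outflow USD, and Total USD.
    for row in details.iter_rows(min_row=2, min_col=5, max_col=7):
        for cell in row:
            cell.number_format = USD_FORMAT

    workbook.active = 0  # open on "Contacts"
    workbook.save(path)
```

Keeping the values numeric lets the user sort, filter, and sum the USD columns in Excel.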

### Step 5 — Save and present

Save the XLSX to the outputs directory. Use a descriptive filename like `tres_3rd_party_contacts_<org_name>_<date>.xlsx` (replace spaces and special chars with underscores).
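
A possible way to build that name, assuming a `YYYY_MM_DD` date and one underscore per run of special characters; the function name and the sample organization are hypothetical.

```python
import re
from datetime import date


def output_filename(org_name, today=None):
    """Build a filesystem-safe workbook name from the org name and date."""
    today = today or date.today()
    # Collapse each run of non-alphanumeric characters into one underscore.
    safe_org = re.sub(r"[^A-Za-z0-9]+", "_", org_name).strip("_")
    # Assumption: the date is formatted as YYYY_MM_DD.
    return f"tres_3rd_party_contacts_{safe_org}_{today:%Y_%m_%d}.xlsx"


# Hypothetical organization name.
print(output_filename("Acme Labs, Inc.", date(2024, 1, 31)))
# tres_3rd_party_contacts_Acme_Labs_Inc_2024_01_31.xlsx
```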

Present the file to the user with a brief summary:
- How many unique unidentified addresses were found
- Total number of transactions involving these addresses (inflow plus outflow tx counts, summed across all addresses)
- A link to the XLSX file
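
The two figures in that summary can be computed from the deduplicated list, as in this sketch (the `summarize` helper and its wording are illustrative). Summing per-address counts may count a transaction twice if it involves two listed addresses, so treat the total as approximate.

```python
def summarize(entries):
    """Hypothetical helper: one-line summary of the deduplicated addresses."""
    if not entries:
        return "No unidentified addresses found."
    # Per-address counts are summed, so shared transactions may repeat.
    tx_total = sum(e["inflowTxCount"] + e["outflowTxCount"] for e in entries)
    return f"Unique unidentified addresses: {len(entries)}; transactions: {tx_total}"
```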

Then explain what each tab is for:

> **Your workbook has 2 tabs:**
>
> 1. **Contacts** — This is the import-ready sheet. Fill in the **Contact Name** for each address you recognize, and optionally add a **Contact Tag** (e.g. `Exchange`, `Vendor`, `Treasury`). When you're done, use the **contacts import skill** to upload this sheet back into TRES.
>
> 2. **Address details** — Reference tab showing the detected network, activity stats for each address (inflow/outflow transaction counts and USD volumes). Use this to prioritize which addresses to label — the highest-volume counterparties are at the top. The network column helps narrow down which chain the address belongs to.

## Edge Cases

- **No unidentified addresses found**: If the result set is empty, tell the user — it likely means all counterparty addresses are already in the contacts list.
- **Mixed-case addresses**: EVM addresses can appear in different checksummed forms. Always compare in lowercase for deduplication, but preserve the original case in the output.
- **Zero/burn addresses**: Include `0x0000000000000000000000000000000000000000` in the output if it appears — the user may still want to label it as "Burn Address" or similar.
- **Unknown network**: If an address doesn't match any known pattern, set Network to "Unknown". Don't skip the address — it's still a valid counterparty.
