---
name: tres-import-contacts
description: "Import contacts (address book entries) into TRES Finance from a CSV or XLSX file. Use this skill whenever the user wants to import, upload, or bulk-add contacts, address labels, or address book entries into TRES — whether from a file they filled in after using the export-3rd-party-contacts skill, or from any CSV/XLSX that maps addresses to names. Trigger phrases include: 'import contacts', 'upload contacts', 'add contacts from file', 'import address book', 'load contacts into TRES', 'bulk label addresses', 'import the contacts file', 'upload the filled contacts sheet'. Also trigger when the user says something like 'I filled in the contacts file, now import it' or 'here is my contacts spreadsheet, please upload it to TRES'. Do NOT trigger for exporting or extracting unidentified addresses — that's the export-3rd-party-contacts skill. Do NOT trigger for viewing or searching the existing address book."
---

# TRES Finance — Import Contacts from CSV/XLSX

## Goal

Read a user-provided CSV or XLSX file containing address-to-name mappings and import them as contacts into the TRES address book. This is the second half of the contacts workflow: the user previously exported unidentified addresses (via the export skill), filled in names and tags, and now wants to push those labels back into TRES.

## MCP Server

All GraphQL calls use the **user-tres-finance** MCP server (`execute` tool).

## Expected File Format

The file should have these columns (header names are matched case-insensitively):

| Contact Name | Contact Address | Contact Tag |
|---|---|---|
| Binance Hot Wallet | 0xABC... | Exchange |
| Vendor X | 0xDEF... | Vendor |

- **Contact Name** — the label to assign to the address (required for import; rows without a name are skipped)
- **Contact Address** — the blockchain address (required)
- **Contact Tag** — optional tag(s) for the contact. Multiple tags can be separated by commas (e.g. `Exchange, Custodian`)

The column order doesn't matter — the skill matches by header name. The file may contain additional columns (like the "Address details" enrichment columns from the export skill) — those are ignored.
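
A minimal sketch of this header matching. The `find_columns` helper, the short keys (`name`, `address`, `tag`), and the choice to keep the first match when a header repeats are assumptions for illustration:

```python
# Normalized header text -> short key (the short keys are hypothetical).
EXPECTED_HEADERS = {
    "contact name": "name",
    "contact address": "address",
    "contact tag": "tag",
}


def find_columns(header):
    """Map each recognized header to its column index; ignore other columns."""
    columns = {}
    for index, cell in enumerate(header):
        # Treat None as blank, trim whitespace, and match case-insensitively.
        key = EXPECTED_HEADERS.get(str(cell or "").strip().lower())
        # Assumption: if a header repeats, the first occurrence wins.
        if key is not None and key not in columns:
            columns[key] = index
    return columns
```

A missing key in the result means that column was not found in the file.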

## Workflow

### Step 1 — Authenticate

Call `get_viewer` (no arguments) to confirm the session is active and note the organization name.

### Step 2 — Read and parse the file

The user will provide a CSV or XLSX file. Detect the format from the file extension.

**For XLSX files:**
Use Python with `openpyxl==3.1.5`. If not installed, stop and display:
> "openpyxl is not installed. Please run: `python3 -m venv .venv && .venv/bin/pip install openpyxl==3.1.5`"

- If the workbook has multiple sheets, look for one named "Contacts" (case-insensitive). If not found, use the first sheet.
- Read the header row to find the column indices for "Contact Name", "Contact Address", and "Contact Tag" (match case-insensitively, trim whitespace).
- Read all data rows.
- Filter out trailing empty rows — openpyxl sometimes reads extra `None` rows at the bottom of the sheet. Skip any row where all cells are `None` or empty strings.
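
The XLSX steps above can be sketched as follows. The helper names are hypothetical, and the sketch assumes the first non-empty row is the header and that whitespace-only cells count as empty:

```python
import sys

INSTALL_HINT = (
    "openpyxl is not installed. Please run: "
    "python3 -m venv .venv && .venv/bin/pip install openpyxl==3.1.5"
)


def pick_sheet(sheet_names):
    """Return the sheet named 'Contacts' (any case), else the first sheet."""
    for name in sheet_names:
        if name.strip().lower() == "contacts":
            return name
    return sheet_names[0]


def is_empty_row(row):
    """True when every cell is None or blank (assumption: whitespace is blank)."""
    return all(cell is None or str(cell).strip() == "" for cell in row)


def read_xlsx(path):
    """Return (header, data_rows) from the contacts sheet."""
    try:
        from openpyxl import load_workbook
    except ImportError:
        sys.exit(INSTALL_HINT)  # Stop and show the install instructions.

    # data_only=True returns cached cell values instead of formula text.
    workbook = load_workbook(path, read_only=True, data_only=True)
    try:
        sheet = workbook[pick_sheet(workbook.sheetnames)]
        rows = [
            list(row)
            for row in sheet.iter_rows(values_only=True)
            if not is_empty_row(row)
        ]
    finally:
        workbook.close()  # Read-only workbooks keep the file open until closed.

    if not rows:
        return [], []
    # Assumption: the first non-empty row is the header.
    return rows[0], rows[1:]
```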

**For CSV files:**
Use Python's built-in `csv` module.

- Open the file with `encoding='utf-8-sig'` to handle the BOM (byte-order mark) that Excel adds when saving CSVs. Without this, the first header may appear as `\ufeffContact Name` and won't match.
- Try comma delimiter first. If the header row doesn't contain the expected columns, retry with semicolon delimiter (common in European-locale Excel exports).
- Read the header row to find column indices, same matching logic as above.
- Read all data rows.
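
A minimal sketch of the CSV path, showing the BOM handling and the delimiter fallback. The `read_csv` name is hypothetical, and the sketch assumes a delimiter is correct when both required headers appear in the first row:

```python
import csv

# Assumption: these two headers must be present; the tag column is optional.
REQUIRED_HEADERS = {"contact name", "contact address"}


def read_csv(path):
    """Return (header, data_rows), trying comma first, then semicolon."""
    first_row = []
    for delimiter in (",", ";"):
        # utf-8-sig drops a leading BOM; newline="" lets csv handle line endings.
        with open(path, newline="", encoding="utf-8-sig") as handle:
            rows = list(csv.reader(handle, delimiter=delimiter))
        if not rows:
            raise ValueError("The file is empty.")
        first_row = rows[0]
        found = {cell.strip().lower() for cell in first_row}
        if REQUIRED_HEADERS <= found:
            return first_row, rows[1:]
    raise ValueError(f"Expected columns not found. First row: {first_row}")
```

Using `csv.reader` rather than splitting lines by hand keeps a quoted value such as `"Exchange, Custodian"` in a single cell.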

### Step 3 — Validate and filter

For each row:

1. **Skip if Contact Name is blank or missing** — the user hasn't identified this address yet, so there's nothing to import.
2. **Skip if Contact Address is blank or missing** — can't label an address that doesn't exist.
3. **Trim whitespace** from name, address, and tag values.
4. **Parse tags**: if Contact Tag contains commas, split into multiple tags. Trim each tag. Remove empty strings.
5. **Deduplicate by address** (case-insensitive): if the same address appears multiple times, keep the last occurrence (the user likely corrected it). Warn about duplicates.
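
One way to apply these rules, as a sketch. It assumes each row has already been mapped to a dict with hypothetical `name`, `address`, and `tag` keys; the helper names and return shape are also illustrative:

```python
def clean(value):
    """Convert a cell to trimmed text; None becomes an empty string."""
    return "" if value is None else str(value).strip()


def validate_rows(rows):
    """Return (contacts, skipped_counts, duplicate_addresses)."""
    contacts = {}  # Keyed by lowercased address for deduplication only.
    skipped = {"blank_name": 0, "blank_address": 0}
    duplicates = []

    for row in rows:  # Assumption: row keys are "name", "address", "tag".
        name = clean(row.get("name"))
        address = clean(row.get("address"))
        if not name:
            skipped["blank_name"] += 1
            continue
        if not address:
            skipped["blank_address"] += 1
            continue

        # Split on commas, trim each tag, and drop empty strings.
        tags = [tag.strip() for tag in clean(row.get("tag")).split(",") if tag.strip()]

        key = address.lower()
        if key in contacts:
            duplicates.append(address)
        # Later rows overwrite earlier ones; the address keeps its original case.
        contacts[key] = {"address": address, "name": name, "tags": tags}

    return list(contacts.values()), skipped, duplicates
```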

After filtering, report to the user:
- Total rows in the file
- Rows skipped (blank name)
- Rows to import
- Any duplicates found

Then show a preview table of the first 10 rows that will be imported (address, name, tags) and ask the user to confirm before proceeding.
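
A small sketch of the preview, assuming it is rendered as a Markdown table and that each contact is a dict with hypothetical `address`, `name`, and `tags` keys:

```python
def format_preview(contacts, limit=10):
    """Render the first `limit` contacts as a Markdown table (assumed format)."""
    lines = ["| Address | Name | Tags |", "|---|---|---|"]
    for contact in contacts[:limit]:
        values = (contact["address"], contact["name"], ", ".join(contact["tags"]))
        # Escape pipes so a name containing "|" doesn't break the table.
        cells = [value.replace("|", "\\|") for value in values]
        lines.append("| " + " | ".join(cells) + " |")
    return "\n".join(lines)
```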

### Step 4 — Check existing contacts (only for imports with 50+ rows)

For small imports (<50 rows), skip this step and go straight to importing — fetching the entire address book for a handful of contacts adds unnecessary delay.

For larger imports, fetch the current address book to identify which addresses already have labels. This helps the user understand what will be created vs. updated.

```graphql
query AddressBook($limit: Int, $offset: Int) {
  customAccountNameLabel(limit: $limit, offset: $offset) {
    results {
      originalIdentifier
      labelValue
      tags
    }
    totalCount
  }
}
```

Paginate through all results 500 at a time: set `limit` to 500 and advance `offset` until `totalCount` entries have been fetched. Build a lookup dictionary keyed by `originalIdentifier.lower()`.
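
A minimal sketch of the pagination loop. `execute` here is a hypothetical callable standing in for the MCP `execute` tool; it is assumed to take a query string and a variables dict and to return the response's `data` object:

```python
PAGE_SIZE = 500


def fetch_address_book(execute, query):
    """Return existing labels keyed by lowercased address."""
    book = {}
    offset = 0
    while True:
        # Assumption: execute(query, variables) returns the GraphQL `data` dict.
        data = execute(query, {"limit": PAGE_SIZE, "offset": offset})
        page = data["customAccountNameLabel"]
        results = page["results"]
        for entry in results:
            book[entry["originalIdentifier"].lower()] = entry
        offset += len(results)
        # Stop at totalCount; an empty page also ends the loop.
        if not results or offset >= page["totalCount"]:
            return book
```

Stopping on an empty page guards against an endless loop if `totalCount` is higher than the number of entries actually returned.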

Compare against the import list and report:
- **New contacts** — addresses not in the current address book
- **Updates** — addresses that already exist but will get a new name or tags

**Important**: `setCustomAccountNameLabelTags` is a **replace** operation, not append. If a contact currently has tags `["Exchange", "Custodian"]` and the import file has `["Vendor"]`, the old tags will be overwritten. Warn the user about this for any contacts being updated that already have tags.

Present this breakdown to the user before proceeding. If there are updates, list a few examples showing old name → new name so the user can sanity-check.
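
The comparison can be sketched as below. The `compare` helper and the contact dict keys are hypothetical; the sketch assumes `book` maps lowercased addresses to the query's result entries and that tag order doesn't matter:

```python
def compare(contacts, book):
    """Return (new, updates, tag_overwrites) for the import list."""
    new, updates, tag_overwrites = [], [], []
    for contact in contacts:
        existing = book.get(contact["address"].lower())
        if existing is None:
            new.append(contact)
            continue

        old_tags = existing.get("tags") or []
        name_changes = existing["labelValue"] != contact["name"]
        # Rows without tags never call the tag mutation, so tags can't change.
        # Assumption: tag order is not significant.
        tags_change = bool(contact["tags"]) and set(contact["tags"]) != set(old_tags)

        if name_changes or tags_change:
            updates.append((existing, contact))
        if tags_change and old_tags:
            tag_overwrites.append((contact["address"], old_tags, contact["tags"]))
    return new, updates, tag_overwrites
```

Existing contacts whose name and tags already match appear in none of the three lists.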

### Step 5 — Import contacts

For each validated row, make up to two API calls: always set the name, and set tags only when the row has them.

**5a. Set the contact name:**

```graphql
mutation SetContactName($identifier: String, $labelValue: String) {
  setCustomAccountName(identifier: $identifier, labelValue: $labelValue) {
    accountTxsSummary {
      accountIdentifier
      displayName
    }
  }
}
```

Variables:
```json
{
  "identifier": "<the address>",
  "labelValue": "<the contact name>"
}
```

**5b. Set tags (only if the row has tags):**

```graphql
mutation SetContactTags($identifier: String!, $tags: [String]!) {
  setCustomAccountNameLabelTags(identifier: $identifier, tags: $tags) {
    accountTxsSummary {
      accountIdentifier
      displayName
    }
  }
}
```

Variables:
```json
{
  "identifier": "<the address>",
  "tags": ["Exchange", "Custodian"]
}
```
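
A sketch of how one validated row maps to these two mutations. The `plan_calls` helper and the `address`, `name`, and `tags` keys are assumptions; the operation and variable names come from the mutations above:

```python
def plan_calls(contact):
    """Return (operation_name, variables) pairs for one contact, in call order."""
    # Pass the address exactly as it appeared in the file (no case change).
    calls = [
        (
            "SetContactName",
            {"identifier": contact["address"], "labelValue": contact["name"]},
        )
    ]
    # Skip the tag mutation when the row has no tags.
    if contact["tags"]:
        calls.append(
            (
                "SetContactTags",
                {"identifier": contact["address"], "tags": contact["tags"]},
            )
        )
    return calls
```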

**Batching strategy:** The API has no bulk endpoint. For small imports (<20 contacts), send all name mutations in parallel, then all tag mutations in parallel. For larger imports (20+ contacts), process batches of 10 parallel calls to avoid overwhelming the API, and report progress every 25 contacts (e.g. "Imported 25/142...").

**Error handling:** If a mutation fails for a specific address, log the error and continue with the next row. Don't stop the entire import. Collect all failures for the summary.
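
A sketch of the batching and error-handling rules using a thread pool. `set_name` and `set_tags` are hypothetical callables that wrap the two mutations and are assumed to raise on failure. Running names and tags as two phases for large imports, and skipping tags when the name call failed, are also assumptions:

```python
from concurrent.futures import ThreadPoolExecutor

SMALL_IMPORT = 20
BATCH_SIZE = 10
PROGRESS_EVERY = 25


def run_phase(contacts, mutate, batch_size, show_progress):
    """Call `mutate` for each contact in parallel batches; collect failures."""
    succeeded, failures = [], []
    with ThreadPoolExecutor(max_workers=batch_size) as pool:
        for start in range(0, len(contacts), batch_size):
            batch = contacts[start:start + batch_size]
            futures = [pool.submit(mutate, contact) for contact in batch]
            # Wait for the whole batch before submitting the next one.
            for contact, future in zip(batch, futures):
                try:
                    future.result()
                    succeeded.append(contact)
                except Exception as error:  # One failure must not stop the import.
                    failures.append((contact["address"], str(error)))
                done = len(succeeded) + len(failures)  # Counts attempts.
                if show_progress and done % PROGRESS_EVERY == 0:
                    print(f"Imported {done}/{len(contacts)}...")
    return succeeded, failures


def import_contacts(contacts, set_name, set_tags):
    """Return (named, tagged, failures). set_name/set_tags are hypothetical."""
    if not contacts:
        return [], [], []
    small = len(contacts) < SMALL_IMPORT
    batch_size = len(contacts) if small else BATCH_SIZE

    named, name_failures = run_phase(contacts, set_name, batch_size, not small)
    # Assumption: only tag contacts whose name was set successfully.
    with_tags = [contact for contact in named if contact["tags"]]
    tagged, tag_failures = run_phase(with_tags, set_tags, batch_size, False)
    return named, tagged, name_failures + tag_failures
```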

### Step 6 — Summary

After all mutations complete, present a summary:

- Total contacts imported successfully (name set)
- Total contacts with tags set
- Any failures (list the address and error message)

If there were failures, tell the user they can retry by running the skill again with the same file. Already-imported contacts are simply set to the same name again (the name mutation is idempotent).
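
A small sketch of the summary output; the `format_summary` helper, its wording, and the `(address, error)` shape of each failure are assumptions:

```python
def format_summary(named_count, tagged_count, failures):
    """Build the final report. Assumption: failures are (address, error) pairs."""
    lines = [
        f"Contacts imported (name set): {named_count}",
        f"Contacts with tags set: {tagged_count}",
        f"Failures: {len(failures)}",
    ]
    lines.extend(f"- {address}: {error}" for address, error in failures)
    if failures:
        # Only suggest a retry when something actually failed.
        lines.append("Run the skill again with the same file to retry.")
    return "\n".join(lines)
```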

## Edge Cases

- **File has no header row**: If the first row doesn't contain recognizable column names, tell the user the expected format and ask them to fix the file.
- **File has wrong columns**: If "Contact Address" column can't be found, the file isn't usable. Report which columns were found and what's expected.
- **Empty file**: If the file has headers but no data rows, tell the user.
- **All names blank**: If every row has a blank Contact Name, tell the user — they probably uploaded the unfilled template by mistake.
- **Very large files (>500 rows)**: Warn the user this will take a while and ask for confirmation.
- **Special characters in names**: Pass them through as-is; TRES handles Unicode in labels.
- **Mixed-case addresses**: The `setCustomAccountName` mutation accepts addresses as-is. Don't normalize case; pass the original value from the file.
- **Tag with extra spaces**: `" Exchange , Custodian "` → trim to `["Exchange", "Custodian"]`.
- **Address not in any transaction**: The mutations work even for addresses that TRES has never seen in a transaction — they create the address book entry regardless.
- **Tags overwrite**: `setCustomAccountNameLabelTags` replaces existing tags entirely. If the user only wants to add tags, they would need to merge with existing tags first (the skill does not do this automatically — it's a replace operation). Flag this to the user when updating existing contacts that already have tags.
- **CSV BOM prefix**: Excel-saved CSVs include a UTF-8 BOM (`\ufeff`) that corrupts the first column header. Always open CSVs with `encoding='utf-8-sig'`.
- **Semicolon-delimited CSVs**: European Excel exports use `;` instead of `,`. If comma parsing doesn't find the expected headers, retry with semicolon.
- **Trailing empty rows in XLSX**: openpyxl can return empty rows at the end of the sheet. Skip rows where all values are `None` or empty.
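
The file-level cases above can be checked in one pass before any API call. This is a sketch: the `preflight` helper, its status values (`stop`, `confirm`, `ok`), and the message text are hypothetical:

```python
KNOWN_HEADERS = {"contact name", "contact address", "contact tag"}
REQUIRED_HEADERS = ("contact name", "contact address")
LARGE_FILE_ROWS = 500


def preflight(header, rows):
    """Return (status, message); the status names are illustrative."""
    normalized = [str(cell or "").strip().lower() for cell in header]

    if not KNOWN_HEADERS & set(normalized):
        return "stop", "No recognizable header row."
    missing = [name for name in REQUIRED_HEADERS if name not in normalized]
    if missing:
        return "stop", f"Missing columns {missing}; found {list(header)}."
    if not rows:
        return "stop", "The file has headers but no data rows."

    name_index = normalized.index("contact name")
    # Rows shorter than the header count as having a blank name.
    has_name = any(
        name_index < len(row) and str(row[name_index] or "").strip() for row in rows
    )
    if not has_name:
        return "stop", "Every Contact Name is blank (unfilled template?)."
    if len(rows) > LARGE_FILE_ROWS:
        return "confirm", f"{len(rows)} rows will take a while. Continue?"
    return "ok", ""
```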
