---
name: tres-invoice-bill-matching
description: >
  Match TRES ledger transactions to ERP invoices/bills (AP/AR) and optionally sync them to the connected ERP
  (Xero, QuickBooks Online, NetSuite). Trigger this skill whenever the user wants to match, link, close,
  reconcile, or sync an invoice or bill against a blockchain transaction — even if they don't say "skill" or
  use those exact words. Trigger phrases include: "match this invoice to a transaction", "match a bill to tx",
  "close invoice INV-123", "close bill 9988", "link this tx to a bill", "pay this invoice from this transaction",
  "set up this tx as AP", "set up this tx as AR", "sync this transaction as AP/AR", "match AP/AR", "find the
  invoice/bill for this hash", "what bill does this tx pay". Trigger ONLY for explicit AP/AR matching/closing
  intent — do NOT trigger for general transaction explanations (use tres-tx-story), for ingesting an explorer
  link into the ledger (use tres-explorer-tx-to-ledger), or for ERP connection setup itself (use tres-settings-management).
---

# TRES — Invoice/Bill Matching & ERP Sync

End-to-end workflow that lets the user close an open ERP invoice or bill against a blockchain transaction in
the TRES ledger, then optionally push the matched entry to the connected ERP.

The flow is the same regardless of which side the user starts from (a transaction hash or an invoice/bill ID).
The skill walks through seven conversational steps (verify ERP → identify input → fetch & suggest → user picks
→ configure payment account & fiat → confirm & apply → loop). Stay terse: show numbered options, capture the
user's pick, move on. Never run a mutation without an explicit "yes" from the user.

---

## Ground rules

1. **Identify the org first.** Begin with `get_viewer` and tell the user "You're connected to **{orgName}**."
   This lets the user catch a wrong token before anything is written to the wrong org.
2. **Read before write.** Always fetch the current state of the transaction, invoice/bill, and payment account
   before showing a change summary. An extra query costs less than a write based on stale data.
3. **Mutations require explicit approval.** Show a summary table (Transaction · Invoice/Bill · Payment Account ·
   Fiat alignment · Sync) and ask "Apply these changes?" before any mutation. Only proceed on a clear yes.
4. **Use schema introspection when in doubt.** Field names, enum values, and argument shapes can drift. If a
   query/mutation errors with "unknown field" or "invalid enum", call `introspect(<TypeName>)` or
   `build_query(<operationName>)` and adjust — don't guess. Operations specifically called out as "verify at
   runtime" below are the ones most likely to need this.
5. **The skill is a loop.** After a successful match, ask "Match another?" and restart from Step 2. Don't
   re-check the ERP — that only happens once per session.
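
Rule 4 can be sketched as a small retry wrapper for read queries. This is a minimal sketch, assuming responses
use the standard GraphQL `errors[].message` shape; `run_read`, `run`, and `rebuild` are hypothetical names, and
`rebuild` stands in for calling `introspect`/`build_query` and correcting the query.

```python
from typing import Callable

# Error fragments named in rule 4; matching them case-insensitively is an assumption.
DRIFT_MARKERS = ("unknown field", "invalid enum")


def run_read(query: str, run: Callable[[str], dict], rebuild: Callable[[str], str]) -> dict:
    """Run a read query; on schema drift, rebuild it and retry exactly once."""
    response = run(query)  # hypothetical: executes the query, returns parsed JSON
    messages = [e.get("message", "").lower() for e in response.get("errors") or []]
    if any(marker in msg for msg in messages for marker in DRIFT_MARKERS):
        # hypothetical: returns a query corrected against the introspected schema
        return run(rebuild(query))
    return response
```

The sketch covers reads only, so that a corrected mutation is never re-sent without the user seeing it.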

---

## Step 1 — Verify ERP is connected

Run:
```graphql
query { integration(first: 50) { results { id integratedApp isErp connectionStatus companyName } } }
```

Filter the results where `isErp == true` and `connectionStatus == "ACTIVE"`. The supported ERPs you should
recognize are **Xero**, **QuickBooks Online (QBO)**, and **NetSuite** — `integratedApp` values are `XERO`,
`QUICKBOOKS`, and `NETSUITE`. (If you encounter unknown values, `introspect("IntegrationsQueryNode")` will
confirm the enum.) Ignore rows where `integratedApp` is empty — the API occasionally returns a null row.

- **No connected ERP:** Tell the user they need to connect one before matching can happen, point them at
  `https://app.tres.finance/settings/integrations`, and stop.
- **One connected ERP:** Use it implicitly and just mention "Matching against **{companyName}** ({integratedApp})."
- **Multiple connected ERPs:** Ask which one to use — different ERPs have separate invoice/bill stores.

Cache the chosen ERP's `id`, `integratedApp`, and `companyName` for later steps and the loop.
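
The filtering and branching in this step can be sketched as follows. Field names and enum values come from the
query above; the helper names and the returned action strings are hypothetical.

```python
KNOWN_ERPS = {"XERO", "QUICKBOOKS", "NETSUITE"}


def active_erps(results: list) -> list:
    """Keep active ERP rows, dropping null rows and rows with an empty integratedApp."""
    return [
        row for row in results
        if row and row.get("integratedApp")
        and row.get("isErp") and row.get("connectionStatus") == "ACTIVE"
    ]


def next_action(erps: list) -> str:
    """Return a hypothetical action label for the filtered rows."""
    if not erps:
        return "stop"        # point the user at the integrations page
    if any(row["integratedApp"] not in KNOWN_ERPS for row in erps):
        return "introspect"  # confirm the enum before going further
    return "use" if len(erps) == 1 else "ask"
```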

---

## Step 2 — Identify what the user has

Ask whether they have:
- a **transaction hash** (e.g. `0x…`) — best case, pins the match immediately,
- an **invoice/bill ID or number** (numeric internal ID, or the human-facing `invoiceNumber`/`billNumber`),
- or **both**.

If they have neither, require at least one. If they're not sure whether their identifier is an invoice or a
bill, accept it and try both lookups in Step 3.

Also accept loose forms — "INV-123", "Bill 9988", "the bill for Acme last week". The `freeText` filter on
`erpInvoices` / `erpBills` handles these.

**Before moving on, always ask for the transaction date (or an approximate date range) if they haven't given
a tx hash.** Ledger volume is high, and date is the single most useful filter for narrowing candidates. Also
offer: *"If you happen to have the tx hash, paste it now; it pins the match exactly."* Date bounds the search
in both directions: tx→bill uses the transaction's own timestamp, and bill→tx uses the date the user supplies.
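
One way to sort the user's identifiers is sketched below. It assumes EVM-style hashes (`0x` plus 64 hex digits),
so other chains would need their own patterns; `classify`, `needs_date`, and the labels are hypothetical.

```python
import re

# Assumption: EVM-style transaction hash only.
TX_HASH = re.compile(r"0x[0-9a-fA-F]{64}")


def classify(identifier: str) -> str:
    """Label a single identifier supplied by the user."""
    text = identifier.strip()
    if TX_HASH.fullmatch(text):
        return "tx_hash"
    if text.isdecimal():
        return "id_or_number"  # try the id lookup first, then freeText
    return "free_text"         # e.g. "INV-123" or "Bill 9988"


def needs_date(identifiers: list) -> bool:
    """Ask for a date whenever no tx hash was provided."""
    return not any(classify(i) == "tx_hash" for i in identifiers)
```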

---

## Step 3 — Fetch the known object and produce ranked match suggestions

There are two branches. Pick by what the user provided. If they provided both a tx hash *and* an invoice/bill
ID, skip ahead to Step 5 (match is already determined).

### Branch A — User has a transaction hash

1. Fetch the transaction with its sub-transactions:
   ```graphql
   query GetTx($hash: String!) {
     transaction(identifier: $hash, currency: "usd", limit: 1) {
       results {
         id identifier timestamp platform
         children {
           id amount balanceFactor isInternalTransfer
           fiatValue
           sender    { identifier displayName isInternal }
           recipient { identifier displayName isInternal }
           asset { symbol identifier }
         }
       }
     }
   }
   ```
2. Pick the **relevant sub-transaction**. Skip gas, skip internal transfers, prefer the one with the user's
   wallet on one side and an external counterparty on the other. Determine direction:
   - `balanceFactor` negative → outflow → look for a **bill** to close.
   - `balanceFactor` positive → inflow → look for an **invoice** to close.
   If multiple sub-txs qualify (e.g., a swap with multiple legs), present them and let the user pick one.
3. **For invoices (inflow), try backend match suggestions first** — they are pre-computed and ranked:
   ```graphql
   query Suggest($subTxIds: [String]!) {
     subTransactionToInvoiceMatchSuggestions(
       subTransactionId_In: $subTxIds, minScore: 0.3, ordering: "-score", first: 10
     ) {
       results {
         id score confidenceTier
         scoreBreakdown { txHashMatch primaryMatchFactors }
         invoice {
           id invoiceId invoiceNumber customerName origAmount balance dueDate billingStatus
           integration { integratedApp companyName }
         }
       }
     }
   }
   ```
   Important: this endpoint is **invoice-only**. For **bills (outflow), skip straight to the fallback below**
   — there is no backend bill-suggestion query exposed in the schema.
4. **Fallback (zero invoice suggestions, or always for bills):** query `erpInvoices` (inflow) or `erpBills`
   (outflow), filtered by:
   - amount window: `±20%` of the sub-tx fiat value,
   - date window: `dateCreated_Range = [tx.timestamp − 60d, tx.timestamp]`. This flow treats bills/invoices as
     issued at or *before* the payment, so exclude anything dated after the transaction.
   - contact: if the user has named a vendor/customer, pass that name as `freeText`. Do NOT try to match the
     on-chain recipient address to an ERP contact; ERP contact identifiers (from QBO/Xero/NetSuite) are
     internal IDs, never wallet addresses. Some contact labels *happen to resemble* the vendor name, but the
     schema has no similarity filter, so search `vendor`/`customer` names through `freeText`.

   Rank the fallback set client-side by: amount proximity → date proximity (prefer the most recent
   bill/invoice before the tx) → name hits in `freeText` output.
5. Present the top ≤5 as a numbered list (never more — too many choices is worse than too few). For each row
   show: confidence tier, $ amount, customer/vendor name, `invoiceNumber`/`billNumber`, due date, and the
   `primaryMatchFactors` (e.g. `amount_exact`, `contact_match`). Best-fit first.
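
The sub-transaction selection and fallback ranking in Branch A can be sketched as below. The
query above fetches no gas flag, so `gas_ids` is a hypothetical set supplied by the caller, and `parse_date`
is a caller-supplied function that turns a `dateCreated` value into a date.
All function names are hypothetical.

```python
from datetime import date, timedelta
from decimal import Decimal
from typing import Callable


def relevant_sub_txs(children: list, gas_ids: set) -> list:
    """Drop gas legs and internal transfers; prefer legs with exactly one internal side."""
    legs = [
        c for c in children
        if c["id"] not in gas_ids  # gas legs are identified by the caller
        and not c["isInternalTransfer"]
    ]
    preferred = [c for c in legs if c["sender"]["isInternal"] != c["recipient"]["isInternal"]]
    return preferred or legs


def entity_type(sub_tx: dict) -> str:
    """Outflow pays a bill; inflow settles an invoice."""
    return "bill" if float(sub_tx["balanceFactor"]) < 0 else "invoice"


def rank_fallback(rows: list, fiat: Decimal, tx_date: date, parse_date: Callable, name_hint: str = "") -> list:
    """Apply the ±20% and 60-day windows, then sort by amount, recency, and name hit."""
    low, high = fiat * Decimal("0.8"), fiat * Decimal("1.2")
    earliest = tx_date - timedelta(days=60)
    hint = name_hint.lower()
    scored = []
    for row in rows:
        amount = Decimal(str(row["origAmount"]))
        created = parse_date(row["dateCreated"])
        if not (low <= amount <= high and earliest <= created <= tx_date):
            continue
        name = (row.get("vendorName") or row.get("customerName") or "").lower()
        name_miss = 0 if hint and hint in name else 1
        scored.append(((abs(amount - fiat), (tx_date - created).days, name_miss), row))
    scored.sort(key=lambda pair: pair[0])
    return [row for _, row in scored[:5]]  # never more than five
```

Sorting on a tuple makes the ordering strictly lexicographic: date only breaks ties on amount, and the name hit
only breaks ties on both.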

### Branch B — User has an invoice/bill ID or number

1. Resolve the entity. Try `erpInvoices` first, then `erpBills` if it's not an invoice (or vice versa if the
   user said "bill"). For **invoices**, include the embedded suggestions:
   ```graphql
   query GetInvoice($id: Float, $text: String) {
     erpInvoices(id: $id, freeText: $text, first: 1) {
       results {
         id invoiceNumber customerName origAmount balance dateCreated dueDate billingStatus
         depositAccount { id name }
         integration { integratedApp companyName }
         suggestedSubTransactionMatches {
           id score confidenceTier
           subTransaction {
             id amount fiatValue
             sender    { identifier }
             recipient { identifier }
             asset { symbol identifier }
             tx { identifier timestamp platform }
           }
         }
       }
     }
   }
   ```
   For **bills**, query `erpBills`. Bills do **not** expose `suggestedSubTransactionMatches`, so fetch only the
   bill metadata (`id billNumber vendorName vendorId origAmount balance dateCreated dueDate billingStatus
   configuredAsset { identifier } depositAccount { id name } integration { integratedApp companyName }`) and go
   straight to the fallback step. For either entity type, if the `id` lookup returns nothing, retry with
   `freeText: $userInput`.
2. For invoices, use the embedded `suggestedSubTransactionMatches` as the ranked list.
3. **Fallback (zero invoice suggestions, or always for bills):**
   - First, **ask the user for an approximate date of payment** (and remind them: "if you have the tx hash,
     that's fastest"). Payments happen on or after the bill/invoice date, usually within days — not before.
     Default to a window of `[dateCreated, dateCreated + 60 days]` if they can't be specific.
   - Query `transaction` with **server-side filters** so we don't pull the entire ledger. Use:
     - `platform: <configuredNetwork or user's network>` (e.g. `"ethereum"`),
     - `timestamp_Gte` / `timestamp_Lte` → the user-supplied date window,
     - `children_Asset_Identifier_In: [<assetIdentifier>]` → the bill's `configuredAsset.identifier` (e.g. the
       USDC contract), or the invoice's expected asset,
     - `children_FiatValue_Between: "<low>,<high>"` → fiat window around `origAmount` (e.g. `±20%`). This is
       a **string** of two comma-separated numbers. Example: `"0.4,0.6"` for a $0.50 bill.
     - Optionally `children_BalanceFactor: -1` (outflow, for bills) or `1` (inflow, for invoices).
     - Use `children_Amount_Between` as an additional filter only when the fiat price can't be trusted
       (pre-priced historical assets, etc.).
   - If the resulting set is still large, ask the user for a tighter date or an amount refinement before
     presenting.
4. Present **up to 5** candidate transactions as a numbered list — show for each:
   **tx hash (truncated `0xabcd…1234`), sender → recipient addresses (same shortened form), token amount +
   symbol, fiat value, and timestamp.** The tx hash is the user-facing identifier they recognize; the raw
   addresses and token amounts disambiguate when fiat alone is too ambiguous (many txs cluster near the same
   amount). **Never show internal IDs like `subTxId` to the user — they're meaningless to them.** Hold the
   `subTxId` internally for the mutation; reference the tx by its hash in all user-visible output.
   If there are no good matches, say so and ask for a tx hash instead of listing weak guesses.
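
The server-side filters for the Branch B fallback can be assembled as in this sketch. The filter names come from
the list above; `fallback_filters` is a hypothetical helper, and `created` is the entity's `dateCreated`,
passed in as a date by the caller.

```python
from datetime import date, timedelta
from decimal import Decimal
from typing import Optional


def fallback_filters(entity_type: str, entity: dict, created: date, platform: str, asset_id: str,
                     start: Optional[date] = None, end: Optional[date] = None) -> dict:
    """Build `transaction` arguments for the bill/invoice → tx search."""
    start = start or created                      # default window starts at creation
    end = end or created + timedelta(days=60)     # and runs 60 days forward
    amount = Decimal(str(entity["origAmount"]))
    low = (amount * Decimal("0.8")).normalize()
    high = (amount * Decimal("1.2")).normalize()
    return {
        "platform": platform,
        # Timestamps are sent as ISO 8601 UTC strings.
        "timestamp_Gte": f"{start.isoformat()}T00:00:00Z",
        "timestamp_Lte": f"{end.isoformat()}T23:59:59Z",
        "children_Asset_Identifier_In": [asset_id],
        # One string, two comma-separated numbers; `:f` avoids exponent notation.
        "children_FiatValue_Between": f"{low:f},{high:f}",
        "children_BalanceFactor": -1 if entity_type == "bill" else 1,
    }
```

For a $0.50 bill this produces `"0.4,0.6"`, matching the example above. `Decimal` keeps binary floating-point
noise out of the filter string.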

---

## Step 4 — User picks a match (or asks for more)

Prompt: *"Pick a number, or type `more` to widen the search (give me a contact name, date, or amount to focus
on)."*

- On a number: capture the chosen `(subTxId, invoiceOrBillId, entityType)` and continue to Step 5.
- On `more`: re-query with looser windows or with the user's added hints (contact filter, expanded date range,
  amount range), present a fresh list, repeat.
- On "none of these" or similar: stop gracefully — *"OK, no match made. Tell me when you have more info."*
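
The three reply types can be sketched as a small parser. `parse_pick` and its action labels are hypothetical,
and re-prompting on an out-of-range number or unrecognized reply is an assumption.

```python
def parse_pick(reply: str, candidates: list) -> tuple:
    """Map the user's reply to an (action, payload) pair."""
    text = reply.strip()
    lowered = text.lower()
    if text.isdecimal() and 1 <= int(text) <= len(candidates):
        # The displayed list is 1-indexed; each candidate holds the internal IDs.
        return "pick", candidates[int(text) - 1]
    if lowered.startswith("more"):
        return "more", text[4:].strip()  # any trailing text is treated as a search hint
    if lowered.startswith("none"):
        return "stop", None
    return "reprompt", None  # assumption: ask again rather than guess
```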

---

## Step 5 — Configure payment account and (optional) fiat alignment

Once a match pair is chosen:

1. **Deposit account (for `matchApAr.depositAccountId`).** This is an **ERP integration account**
   (the GL account in Xero/QBO/NetSuite that the invoice/bill payment will post against, e.g. "Crypto Wallet – ETH"
   or "Cash and cash equivalents"). It is NOT a TRES internal/wallet account. The foreign key references
   `schema_integrationaccount`; the value lives on `ErpBill.depositAccount` / `ErpInvoice.depositAccount`
   as `IntegrationAccountQuery { id name type value }`.

   Resolution order:
   1. **Use the pre-set one on the bill/invoice.** When the entity was created in the ERP, the user
      typically already picked a deposit account. Read `erpBills.results[].depositAccount.id` (or
      `erpInvoices.results[].depositAccount.id`). If it's non-null, use that id as `depositAccountId`
      and just mention it in the summary — no prompt.
   2. **Otherwise ask.** Query `integrationAccount(integration: <erpId>, first: 100)` and show the
      user the ASSET-type accounts (cash/wallet/crypto GL accounts) as a numbered list; capture the
      chosen `integrationAccount.id`.
   3. `paymentToInternalAccounts` maps *wallet → asset* on the tres side and is useful for payout
      workflows — it is **not** the source of `depositAccountId` for `matchApAr`. Don't reach for it
      here.

2. **Fiat alignment.** Compare the sub-tx `fiatValue` to the invoice/bill `origAmount`. Three cases:
   - `fiatValue` is **null or 0**: ask *"This transaction has no fiat value set. Align it to ${origAmount}
     so the {bill/invoice} closes fully? (y/n)"* — **no default**, require an explicit yes.
   - `fiatValue` differs from `origAmount`: ask *"Align tx fiat value from $X to $Y so the AP/AR
     closes fully? (y/n)"* — **no default**, require an explicit yes.
   - Values match: skip.
   **Never run `setManualFiatValue` without a clear yes** — even if the user's original request implied
   "close the invoice", the fiat alignment is a separate write and needs its own consent. If they say no,
   the match still proceeds but the entity may stay partially paid.
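
Both decisions in this step can be sketched as pure functions that only decide what to ask. Assumptions: the
account `type` value is the literal `"ASSET"`, `fiatValue` and `origAmount` are in the same currency (USD), and
values are compared at cent precision. The helper names are hypothetical.

```python
from decimal import Decimal
from typing import Optional

CENT = Decimal("0.01")  # assumption: compare at cent precision


def resolve_deposit_account(entity: dict, integration_accounts: list) -> tuple:
    """Return (preset account id, []) or (None, accounts the user must choose from)."""
    preset = entity.get("depositAccount")
    if preset and preset.get("id") is not None:
        return int(preset["id"]), []
    # Assumption: asset accounts report type == "ASSET".
    return None, [a for a in integration_accounts if a["type"] == "ASSET"]


def fiat_prompt(fiat_value, orig_amount, entity_type: str) -> Optional[str]:
    """Return the alignment question, or None when the values already match."""
    target = Decimal(str(orig_amount)).quantize(CENT)
    if fiat_value is None or Decimal(str(fiat_value)) == 0:
        return (f"This transaction has no fiat value set. Align it to ${target} "
                f"so the {entity_type} closes fully? (y/n)")
    current = Decimal(str(fiat_value)).quantize(CENT)
    if current != target:
        return (f"Align tx fiat value from ${current} to ${target} "
                "so the AP/AR closes fully? (y/n)")
    return None
```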

---

## Step 6 — Confirm and apply

Show this summary table — use **human-readable values only**: tx hash (truncated), deposit account **name**
(never its id), invoice/bill number or customer/vendor name. Internal IDs (`subTxId`, `depositAccountId`,
DB `entityId`) are for the mutation payload, never for the user.

| | |
|---|---|
| Transaction | `0xabcd…1234` · {asset.symbol} {amount} · ${fiatValue} |
| Invoice/Bill | `{invoiceNumber or billNumber}` · {customer/vendor} · ${origAmount} {currency} |
| Payment account | {depositAccount.name} |
| Align fiat | yes → ${origAmount} / no |
| Sync to ERP after match | yes / no |
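
The table rows can be built as in this sketch, which reads only human-readable fields so no internal ID reaches
the output. `short` and `summary_rows` are hypothetical helpers; the truncation follows the `0xabcd…1234` form.

```python
def short(value: str) -> str:
    """Truncate a hash or address to its first 6 and last 4 characters."""
    return f"{value[:6]}…{value[-4:]}"


def summary_rows(tx_hash: str, sub_tx: dict, entity: dict, account: dict,
                 currency: str, align: bool, sync: bool) -> list:
    """Return (label, value) rows; no `id` field is ever read."""
    number = entity.get("invoiceNumber") or entity.get("billNumber")
    party = entity.get("customerName") or entity.get("vendorName")
    amount = entity["origAmount"]
    asset = f"{sub_tx['asset']['symbol']} {sub_tx['amount']}"
    return [
        ("Transaction", f"`{short(tx_hash)}` · {asset} · ${sub_tx['fiatValue']}"),
        ("Invoice/Bill", f"`{number}` · {party} · ${amount} {currency}"),
        ("Payment account", account["name"]),
        ("Align fiat", f"yes → ${amount}" if align else "no"),
        ("Sync to ERP after match", "yes" if sync else "no"),
    ]
```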

Ask: *"Apply these changes to **{orgName}**? (yes/no)"* — only proceed on yes. Treat this as approval for
the **match only**. Fiat alignment and ERP sync each need their own explicit yes captured earlier (Step 5
for fiat, the prompt below for sync) — even if the user's opening request said "sync to QBO", still confirm
here, because the request was issued before they saw the actual match details.
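
The per-write consent rule amounts to a lookup with no default, as in this sketch. The `approved` helper, the
write labels, and the set of accepted replies are assumptions.

```python
# Assumption: only these replies count as a clear yes.
EXPLICIT_YES = {"y", "yes"}


def approved(replies: dict, write: str) -> bool:
    """True only if the user answered yes to the prompt for this specific write."""
    # A missing reply is a no, so approving "match" never approves "sync".
    return replies.get(write, "").strip().lower() in EXPLICIT_YES
```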

Then run mutations in this order, reporting the result of each:

1. **Match (always):**
   ```graphql
   mutation Match($entityType: String!, $matches: [SubTxMatchInput]!) {
     matchApAr(entityType: $entityType, matches: $matches) {
       results { subTxId entityId depositAccountId }
     }
   }
   ```
   Variables:
   - `entityType`: **lowercase** — `"invoice"` or `"bill"`. Uppercase values are rejected with
     `Invalid entity_type`.
   - `matches[].subTxId`: string (e.g. `"4548595830"`).
   - `matches[].entityId`: **integer** — the DB `id` of the invoice/bill (from `erpInvoices.results[].id`
     / `erpBills.results[].id`), NOT the human-facing `invoiceNumber`/`billNumber`. Passing a string
     errors with *"Int cannot represent non-integer value"*; passing a bill number looks up nothing
     and errors with *"One or more Bill IDs not found"*.
   - `matches[].depositAccountId`: **integer** — the integration account id (see Step 5).

2. **Fiat alignment (only if user opted in):**
   ```graphql
   mutation AlignFiat($id: String!, $newFiatValue: String!, $currency: String) {
     setManualFiatValue(id: $id, newFiatValue: $newFiatValue, currency: $currency) { success }
   }
   ```
   Pass the sub-transaction ID as `id`, the target value as a string in `newFiatValue` (e.g. `"123.45"`, the
   invoice/bill `origAmount`), and `currency: "usd"`. If the response returns an error about a "locked
   period", the accounting period containing the tx is closed — surface that to the user; don't try to force.

3. **ERP sync (ask first, every time):** *"Sync this transaction to {erpName} now? (y/n)"* — **never sync
   without an explicit yes at this point**, even if the user's original ask included "and sync to QBO". The
   sync call is visible in the ERP and harder to undo than the match itself, so it gets its own gate. If yes:
   ```graphql
   mutation Sync($txIds: [String]!, $entityType: String!) {
     syncSpecificTransactions(transactionIds: $txIds, entitySourceType: $entityType) { status }
   }
   ```
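   `entitySourceType` takes the same value as `entityType` in the match call. If unsure whether `transactionIds`
   expects the transaction `id` or its hash, check with `build_query` before sending.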
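
The type rules for the three mutations can be enforced while building the variables, as in this sketch. Variable
names match the operations above; the builder functions are hypothetical.

```python
def match_variables(entity_type: str, sub_tx_id, entity_db_id, deposit_account_id) -> dict:
    """Variables for `Match`, coerced to the types the API accepts."""
    entity_type = entity_type.lower()  # uppercase is rejected with Invalid entity_type
    if entity_type not in ("invoice", "bill"):
        raise ValueError(f"unsupported entity type: {entity_type}")
    return {
        "entityType": entity_type,
        "matches": [{
            "subTxId": str(sub_tx_id),                    # string
            "entityId": int(entity_db_id),                # DB id, not the invoice/bill number
            "depositAccountId": int(deposit_account_id),  # integration account id
        }],
    }


def align_variables(sub_tx_id, orig_amount) -> dict:
    """Variables for `AlignFiat`; the amount is sent as a string."""
    return {"id": str(sub_tx_id), "newFiatValue": str(orig_amount), "currency": "usd"}


def sync_variables(tx_ids: list, entity_type: str) -> dict:
    """Variables for `Sync`; entityType mirrors the match call."""
    return {"txIds": [str(t) for t in tx_ids], "entityType": entity_type.lower()}
```

The `int()` cast rejects a value like `"INV-123"`, but it cannot tell a numeric bill number such as `9988` from a
DB id, so `entity_db_id` still has to come from `results[].id`.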

When reporting results back to the user, refer to the transaction by its **tx hash** (truncated) and the
deposit account by **name** — never by `subTxId` or `depositAccountId`. Those internal IDs are for debugging,
not user output.

If any mutation errors, surface the error message verbatim and offer to retry. The match is the call that
actually links the records, so if it fails, do not run fiat alignment or sync.
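
The ordering and error handling can be sketched as below. `run` and `confirm_sync` are hypothetical callbacks,
and pausing before the sync prompt when fiat alignment fails is an assumption made here so the user can retry
first.

```python
from typing import Callable, Optional


def apply_changes(run: Callable[[str], Optional[str]], align_fiat: bool,
                  confirm_sync: Callable[[], bool]) -> list:
    """Run mutations in order; `run` returns an error message, or None on success."""
    error = run("matchApAr")
    report = [("matchApAr", error)]
    if error:
        return report  # nothing was linked, so later writes are skipped
    if align_fiat:     # consent captured in Step 5
        error = run("setManualFiatValue")
        report.append(("setManualFiatValue", error))
        if error:
            return report  # assumption: stop here and offer a retry
    if confirm_sync():  # asked now, regardless of the opening request
        report.append(("syncSpecificTransactions", run("syncSpecificTransactions")))
    return report
```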

---

## Step 7 — Loop

Ask: *"Match another transaction or invoice/bill? (y/n)"*

- yes → restart from Step 2 (skip Step 1 — keep the cached ERP from this session).
- no → wrap up: *"Done. Closed {n} item(s) this session."*
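
The overall session shape can be sketched as a loop around Steps 2 to 6 with Step 1 outside it. The three
callbacks are hypothetical, and ending the session when a pass produces no match is an assumption based on the
"none of these" exit in Step 4.

```python
from typing import Callable, Optional


def run_session(select_erp: Callable[[], Optional[dict]],
                match_one: Callable[[dict], bool],
                ask_another: Callable[[], bool]) -> int:
    """Return the number of items closed in this session."""
    erp = select_erp()  # Step 1 runs once; the result is reused on every pass
    if erp is None:
        return 0        # no connected ERP
    closed = 0
    while match_one(erp):  # Steps 2 to 6; False means no match was made
        closed += 1
        if not ask_another():  # Step 7
            break
    return closed
```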

---

## Verified TRES MCP operations used

| Purpose | Operation | Type |
|---|---|---|
| Org identity | `get_viewer` | MCP tool |
| Schema discovery | `introspect`, `build_query` | MCP tool |
| Check ERP connections | `integration` (filter `isErp=true`) | query |
| Fetch tx by hash | `transaction(identifier:)` | query |
| Fetch invoices (with embedded suggestions) | `erpInvoices` | query |
| Fetch bills (with embedded suggestions) | `erpBills` | query |
| Pre-computed sub-tx → invoice match suggestions | `subTransactionToInvoiceMatchSuggestions` | query |
| COA-mapped payment accounts | `paymentToInternalAccounts` | query |
| Match sub-tx ↔ invoice/bill | `matchApAr` | mutation |
| Align fiat value | `setManualFiatValue` (verify args at runtime) | mutation |
| Sync transactions to the ERP | `syncSpecificTransactions` | mutation |
| Undo a match (on user request) | `manualUnmatchSubtransactions` | mutation |

---

## Out of scope (politely redirect if asked)

- Bulk matching (many ↔ many) — not yet supported by this skill.
- Sending payments (`sendBillPayment`, `sendInvoicePayment`) — separate workflow.
- Connecting or revoking the ERP itself — use the `tres-settings-management` skill.
- Explaining a transaction in narrative form — use `tres-tx-story`.
- Importing an explorer link into the ledger — use `tres-explorer-tx-to-ledger`.
