---
name: tres-ledger-link
description: >
  Build a TRES Finance dashboard ledger URL (Transactions tab) with a precise filter set — date
  range, wallets, assets, tags, status, amount, and more — so it can be shared with a customer or
  reused. Use whenever the user asks for a "ledger link", "dashboard link", "filter URL", or "send
  <customer> a link to <some filtered view>". Scoped to the Transactions tab only (not Accounting,
  Roll Forward, Pivot Tables, Cost Basis, or Trial Balances).
---

# Generate Dashboard Ledger Link

Your job is to produce a working TRES Finance dashboard URL that opens the **Transactions tab of the
ledger** with a precise filter set applied, so the user can share it with a customer (or use it
themselves).

This skill is scoped to the **Transactions tab only**. If the user asks for a link to Accounting,
Roll Forward, Pivot Tables, Cost Basis, or Trial Balances, stop and tell them this skill does not
cover those tabs.

---

## Step 1 — Resolve the org subdomain

The dashboard URL is `https://<org-subdomain>.tres.finance/ledger`.

Resolve `<org-subdomain>` from the MCP `get_viewer` query (use the returned `orgName`). **Do not ask
the user.**

```graphql
query { viewer { orgName } }
```

State the subdomain you used in your final message so the user can correct it in one shot if it is
wrong.
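
A minimal sketch of turning the returned `orgName` into the base URL;
the helper name `ledger_base_url` and the org `acme` are hypothetical.

```python
def ledger_base_url(org_name: str) -> str:
    """Hypothetical helper: build the Transactions-tab base URL from the returned orgName."""
    return f"https://{org_name}.tres.finance/ledger"


# "acme" is a made-up org name.
print(ledger_base_url("acme"))
# https://acme.tres.finance/ledger
```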

---

## Step 2 — Collect the filters the user wants

Read the filters out of the user's request in plain English (date range, wallets, assets, tags,
status, etc.). If a filter is ambiguous (e.g. "USDC" when the org has multiple USDC variants, or "Q1"
without a year), ask before generating the link. A wrong value raises no error; it silently produces
a broken or empty view.

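Only include filters the user explicitly asked for, plus any companion param the Step 3 and Step 4
rules require (e.g. `showSpam=true` alongside `activities=SPAM`). The dashboard fills in defaults for
everything else, so extra params just add noise.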
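
As one illustration of the "ask, don't guess" rule, this sketch expands a quarter such as "Q1 2026"
into concrete dates and refuses to continue when the year is missing. It assumes calendar quarters
(an org on a different fiscal year would need other boundaries), and `quarter_range` is a
hypothetical name.

```python
from calendar import monthrange
from datetime import date
from typing import Optional, Tuple


def quarter_range(quarter: int, year: Optional[int]) -> Tuple[str, str]:
    """Hypothetical helper: return (fromDate, toDate) for a calendar quarter."""
    if year is None:
        # Ambiguous request: ask the user instead of picking a year.
        raise ValueError(f"Q{quarter} of which year?")
    # Assumption: calendar quarters, so Q1 starts in January.
    first_month = 3 * (quarter - 1) + 1
    last_month = first_month + 2
    last_day = monthrange(year, last_month)[1]  # number of days in the last month
    return date(year, first_month, 1).isoformat(), date(year, last_month, last_day).isoformat()


print(quarter_range(1, 2026))
# ('2026-01-01', '2026-03-31')
```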

---

## Step 3 — Build the URL

Base path is always:

```
https://<org-subdomain>.tres.finance/ledger
```

Do not add a path segment after `/ledger`; the bare path is the Transactions tab.

Append `?` and the query string built from the rules below. URL-encode every value (spaces → `%20`).
A comma inside a single value is encoded (`%2C`); a comma that separates distinct array items stays
literal, because it is the delimiter.
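
A minimal sketch of that encoding rule: encode each item first, then join with a literal comma. The
helper name `encode_value` and the sample values are hypothetical.

```python
from urllib.parse import quote


def encode_value(value) -> str:
    """Hypothetical helper: encode a scalar or a list of items for the query string."""
    items = value if isinstance(value, (list, tuple)) else [value]
    # safe="" also encodes "/", so only the joining commas stay literal.
    return ",".join(quote(str(item), safe="") for item in items)


print(encode_value("Custom date"))        # Custom%20date
print(encode_value("fees, gas"))          # fees%2C%20gas
print(encode_value(["ethereum", "bsc"]))  # ethereum,bsc
```

`urllib.parse.urlencode` is avoided here on purpose: by default it writes spaces as `+`, and with
`doseq=True` it repeats the key for each list item.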

### 3.1 Date & pagination

| Param      | Format / values | Notes |
|------------|-----------------|-------|
| `fromDate` | `YYYY-MM-DD` | UTC date |
| `toDate`   | `YYYY-MM-DD` | UTC date |
| `dateType` | `Month to date`, `Year to date`, `Last 30 days`, `Last month`, `Before this month`, `Custom date`, `All time`, `Year`, `Quarters` | URL-encode spaces. **Omit** if `Last 30 days` (default). For an arbitrary `fromDate`/`toDate` range, use `Custom date`. |
| `page`     | integer | Omit if `1`. |
| `pageSize` | integer | Omit if `20` (default). |

If `dateType=All%20time`, `fromDate` / `toDate` are ignored — do not include them.
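
The date and pagination rules can be sketched as a function that drops defaults. It assumes any
explicit range should be sent as `Custom date`, returns values that still need URL-encoding, and uses
the hypothetical name `date_and_paging_params`.

```python
from datetime import date
from typing import Dict, Optional


def date_and_paging_params(
    date_type: str = "Last 30 days",
    from_date: Optional[date] = None,
    to_date: Optional[date] = None,
    page: int = 1,
    page_size: int = 20,
) -> Dict[str, str]:
    """Hypothetical helper: return only the non-default date and pagination params (unencoded)."""
    params: Dict[str, str] = {}
    # "All time" ignores explicit dates, so they are left out entirely.
    if date_type != "All time" and (from_date or to_date):
        date_type = "Custom date"  # assumption: an explicit range always means Custom date
        if from_date:
            params["fromDate"] = from_date.isoformat()  # YYYY-MM-DD
        if to_date:
            params["toDate"] = to_date.isoformat()
    if date_type != "Last 30 days":
        params["dateType"] = date_type
    if page != 1:
        params["page"] = str(page)
    if page_size != 20:
        params["pageSize"] = str(page_size)
    return params


print(date_and_paging_params(from_date=date(2026, 4, 1), to_date=date(2026, 4, 30)))
# {'fromDate': '2026-04-01', 'toDate': '2026-04-30', 'dateType': 'Custom date'}
```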

### 3.2 Multi-select array filters (comma-joined IDs)

| Param | What goes in it |
|-------|-----------------|
| `internalAccounts` | numeric database ID of org-owned wallets |
| `tags` | wallet group IDs, or `no-label` for unlabeled |
| `thirdPartyAccounts` | raw address string of an external account (sender/receiver identifier on a sub-transaction — not necessarily a named contact in the system) |
| `customNameLabelTags` | contact group IDs |
| `addresses` | raw unidentified address strings |
| `assetClasses` | asset class enum IDs (e.g. `CRYPTO`, `FIAT`, `NFT`) |
| `assets` | asset IDs |
| `activities` | tag IDs **uppercased** (e.g. `SPAM`, `STAKING`), or `no-label` |
| `automations` | automation IDs |
| `platforms` | platform names **lowercased** (e.g. `ethereum`, `bitcoin` — NOT the uppercase enum) |
| `actions` | financial action enum names (e.g. `SEND`, `RECEIVE`) |
| `functions` | decoded function names |
| `applications` | application IDs |
| `protocols` | protocol IDs |
| `methodIds` | 4-byte hex method IDs (`0xa9059cbb`) |
| `transactionHash` | one or more transaction hashes |
| `transactionView` | `readyPending` (default), `onlyReady`, `onlyPending`, `onlyDeleted` |
| `transactionType` | any of `isManual`, `onlyPlug` |
| `filterByBookmark` | bookmark types **lowercased** |
| `missingCounterMatchedTransfers` | `all` (default), `false` (has counter transfer), `true` (no counter transfer) |
| `balanceFactor` | `1` (Inflow), `-1` (Outflow). Typically a single value. |
| `amountAsset` | single asset ID (pair with `amountBetween`) |

If you do not know the exact ID for a multi-select value, look it up first by querying the BFF
(backend-for-frontend) via the `execute` MCP tool. Do **not** guess.
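
Once the IDs are known, the casing rules in the table can be applied mechanically. This sketch
lowercases `platforms` and `filterByBookmark`, uppercases `activities` (except `no-label`), and
assumes every other ID is passed through exactly as looked up; `multi_select` is a hypothetical name.

```python
from urllib.parse import quote

LOWERCASED = {"platforms", "filterByBookmark"}


def multi_select(param: str, values: list) -> str:
    """Hypothetical helper: render one multi-select filter as a single key=value pair."""
    items = [str(value) for value in values]
    if param in LOWERCASED:
        items = [item.lower() for item in items]
    elif param == "activities":
        # Tag IDs are uppercase, but the `no-label` sentinel is not.
        items = [item if item == "no-label" else item.upper() for item in items]
    # Assumption: IDs for all other params already match the schema.
    return f"{param}=" + ",".join(quote(item, safe="") for item in items)


print(multi_select("platforms", ["ETHEREUM", "BITCOIN"]))  # platforms=ethereum,bitcoin
print(multi_select("activities", ["spam", "no-label"]))    # activities=SPAM,no-label
```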

### 3.3 Range filter

| Param | Format | Notes |
|-------|--------|-------|
| `amountBetween` | `<min>,<max>` | Either side may be empty: `100,500` (range), `100,` (≥100), `,500` (≤500). The single comma is required. |
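
A small sketch of the range format, showing that the comma is emitted even when one side is open. The
name `amount_between` is hypothetical, and it assumes bounds are plain numbers with no thousands
separators.

```python
from typing import Optional


def amount_between(minimum: Optional[int] = None, maximum: Optional[int] = None) -> str:
    """Hypothetical helper: render amountBetween with exactly one literal comma."""
    if minimum is None and maximum is None:
        raise ValueError("no bounds given: omit amountBetween instead")
    # Compare against None so that 0 is kept as a real bound.
    low = "" if minimum is None else str(minimum)
    high = "" if maximum is None else str(maximum)
    return f"amountBetween={low},{high}"


print(amount_between(100, 500))     # amountBetween=100,500
print(amount_between(minimum=100))  # amountBetween=100,
print(amount_between(maximum=500))  # amountBetween=,500
```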

### 3.4 Boolean filters (include only when `true`)

`showSpam`, `missingFiat`, `failedTransactions`, `nonTaxableType`, `missingCostBasis`,
`internalTransactions`, `ignoreFee`

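Example: `?showSpam=true&missingFiat=true`. Never emit `=false` for these params, since `false` is the
default. This does not apply to `missingCounterMatchedTransfers` (3.2), where `false` is a distinct
filter value.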
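
A minimal sketch of the "only when `true`" rule; the helper `boolean_params` and its dict input are
hypothetical.

```python
BOOLEAN_FILTERS = (
    "showSpam", "missingFiat", "failedTransactions", "nonTaxableType",
    "missingCostBasis", "internalTransactions", "ignoreFee",
)


def boolean_params(flags: dict) -> str:
    """Hypothetical helper: emit name=true for enabled flags and skip the rest."""
    return "&".join(f"{name}=true" for name in BOOLEAN_FILTERS if flags.get(name))


print(boolean_params({"showSpam": True, "missingFiat": True, "ignoreFee": False}))
# showSpam=true&missingFiat=true
```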

### 3.5 Notes / radio-with-input

| Param | Values |
|-------|--------|
| `commentContains` | `1` = has notes, `-1` = no notes, `0` = show all (omit), or any text string to search note content |
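
One way to map the radio options onto the param, with the hypothetical name `comment_contains`. It
returns `None` for "show all" so the caller can omit the param.

```python
from typing import Optional
from urllib.parse import quote


def comment_contains(has_notes: Optional[bool] = None, text: Optional[str] = None) -> Optional[str]:
    """Hypothetical helper: render commentContains, or None when it should be omitted."""
    if text:
        return "commentContains=" + quote(text, safe="")
    if has_notes is None:
        return None  # "show all" (0) is left out of the URL
    return "commentContains=1" if has_notes else "commentContains=-1"


print(comment_contains(has_notes=False))      # commentContains=-1
print(comment_contains(text="needs review"))  # commentContains=needs%20review
```

A search text of exactly `1`, `-1`, or `0` looks the same as a radio value, so it is probably worth
confirming the intent with the user in that case.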

### 3.6 Other singles

| Param | Format |
|-------|--------|
| `savedFilters` | saved-filter ID (single value) |
| `description` | single string |
| `globalSearch` | single string |

---

## Step 4 — Validate before sending

Walk the URL through this checklist. If any rule fails, fix it before handing it over.

1. Path is exactly `/ledger`. No tab suffix, no `?id=...`.
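2. `fromDate` / `toDate` are paired with `dateType=Custom%20date` (or `dateType` is omitted), never
   with `Last%2030%20days` or `All%20time`. Prefer the explicit `Custom%20date`, since the default
   `dateType` is `Last 30 days`.
3. No `=false` on any boolean filter from 3.4 (`missingCounterMatchedTransfers=false` is allowed).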
4. Multi-select values are **comma-joined**, never repeated keys (`?platforms=ethereum,bsc`, never
   `?platforms=ethereum&platforms=bsc`).
5. `platforms` and `filterByBookmark` values are **lowercased** (`ethereum`, not `ETHEREUM`). All
   other enum IDs match the schema (`SPAM`, not `Spam`; `CRYPTO`, not `crypto`).
6. `amountBetween` always has exactly one comma, even when one side is open.
7. If `activities` includes `SPAM`, also set `showSpam=true` so the link is self-contained.
8. If `transactionHash` is set, the dashboard ignores any date filter. Warn the user if their request
   also includes a date.
9. Spaces are URL-encoded (`Custom date` → `Custom%20date`).
10. Only filters the user asked for are included, plus the companion params rules 2 and 7 call for.
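
Most of the checklist can be checked mechanically. This is a sketch, not the dashboard's own
validation: `check_ledger_url` and the org `acme` are hypothetical, rule 5 is checked only for the
lowercased params, and rule 10 still needs a comparison against the user's request.

```python
from typing import List
from urllib.parse import unquote, urlsplit

BOOLEAN_FILTERS = {
    "showSpam", "missingFiat", "failedTransactions", "nonTaxableType",
    "missingCostBasis", "internalTransactions", "ignoreFee",
}


def check_ledger_url(url: str) -> List[str]:
    """Hypothetical helper: return the checklist rules the URL violates."""
    parts = urlsplit(url)
    # Keep values encoded so literal commas can be told apart from %2C.
    pairs = [pair.partition("=")[::2] for pair in parts.query.split("&") if pair]
    keys = [key for key, _ in pairs]
    raw = dict(pairs)
    has_dates = "fromDate" in raw or "toDate" in raw
    problems = []

    if parts.path != "/ledger" or "id" in raw:
        problems.append("1: path must be exactly /ledger, with no id param")
    if has_dates and unquote(raw.get("dateType", "")) in ("Last 30 days", "All time"):
        problems.append("2: dates paired with the wrong dateType")
    if any(raw.get(name) == "false" for name in BOOLEAN_FILTERS):
        problems.append("3: boolean filter set to false")
    if len(keys) != len(set(keys)):
        problems.append("4: repeated key")
    for name in ("platforms", "filterByBookmark"):
        value = unquote(raw.get(name, ""))
        if value != value.lower():
            problems.append(f"5: {name} must be lowercase")
    if "amountBetween" in raw and raw["amountBetween"].count(",") != 1:
        problems.append("6: amountBetween needs exactly one comma")
    if "SPAM" in raw.get("activities", "").split(",") and raw.get("showSpam") != "true":
        problems.append("7: SPAM activity without showSpam=true")
    if "transactionHash" in raw and has_dates:
        problems.append("8: warn the user that the date filter is ignored")
    if " " in url:
        problems.append("9: unencoded space")
    return problems


print(check_ledger_url("https://acme.tres.finance/ledger?platforms=ETHEREUM&activities=SPAM"))
# ['5: platforms must be lowercase', '7: SPAM activity without showSpam=true']
```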

---

## Step 5 — Hand it over

Send the URL on its own line so it is easy to copy. Briefly state which filters are encoded (and which
subdomain you used) so the user can sanity-check before forwarding to the customer.

Example handoff:

> Built for org `<subdomain>`: filters are platform=ethereum, activities=SPAM, fromDate/toDate Apr
> 2026 (Custom date), showSpam=true.
>
> https://<subdomain>.tres.finance/ledger?fromDate=2026-04-01&toDate=2026-04-30&dateType=Custom%20date&platforms=ethereum&activities=SPAM&showSpam=true

---

## Worked examples

**Ethereum SPAM transactions in April 2026:**

```
https://<subdomain>.tres.finance/ledger?fromDate=2026-04-01&toDate=2026-04-30&dateType=Custom%20date&platforms=ethereum&activities=SPAM&showSpam=true
```

**All-time view of two specific wallets:**

```
https://<subdomain>.tres.finance/ledger?dateType=All%20time&internalAccounts=12345,67890
```

**USD-only large transfers ≥ 50k:**

```
https://<subdomain>.tres.finance/ledger?assetClasses=FIAT&amountBetween=50000,&amountAsset=USD
```

**Failed transactions missing fiat in Q1 2026:**

```
https://<subdomain>.tres.finance/ledger?fromDate=2026-01-01&toDate=2026-03-31&dateType=Custom%20date&failedTransactions=true&missingFiat=true
```

**A specific saved filter:**

```
https://<subdomain>.tres.finance/ledger?savedFilters=12345
```
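
The URLs above can be assembled from a plain filter dict. This sketch uses the hypothetical name
`ledger_url` and the made-up org `acme`, and it assumes IDs, casing, and companion params have already
been resolved per Steps 2 to 4.

```python
from urllib.parse import quote


def ledger_url(subdomain: str, filters: dict) -> str:
    """Hypothetical helper: assemble the final Transactions-tab URL."""
    pairs = []
    for key, value in filters.items():
        if value is None or value is False:
            continue  # unset filters and false booleans are omitted
        if value is True:
            value = "true"
        items = value if isinstance(value, (list, tuple)) else [value]
        pairs.append(f"{key}=" + ",".join(quote(str(item), safe="") for item in items))
    base = f"https://{subdomain}.tres.finance/ledger"
    return f"{base}?{'&'.join(pairs)}" if pairs else base


print(ledger_url("acme", {"dateType": "All time", "internalAccounts": [12345, 67890]}))
# https://acme.tres.finance/ledger?dateType=All%20time&internalAccounts=12345,67890

# An empty string on one side of the range keeps the required comma.
print(ledger_url("acme", {"assetClasses": ["FIAT"], "amountBetween": (50000, ""), "amountAsset": "USD"}))
# https://acme.tres.finance/ledger?assetClasses=FIAT&amountBetween=50000,&amountAsset=USD
```

To send `missingCounterMatchedTransfers=false`, pass the string `"false"`; the Python value `False` is
dropped.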

---

## Rules

- **This skill is for general, ad-hoc filtered views** the user describes in plain English. To pin a
  single just-created transaction so a pending/backdated row shows immediately, set `transactionHash`
  with `dateType=All%20time`.
- **Never hand-craft a ledger URL outside this skill.** Use it whenever the user asks for a ledger,
  dashboard, or filter link.
- **Never include `=false`** on a boolean filter from 3.4.
- **Never repeat a key** (`?x=a&x=b`) — comma-join into one value.
- **Never use display names** where the dashboard expects enum IDs.
- **Always validate** against the Step 4 checklist before responding.
- **Always state** the subdomain and filters used in your handoff message.
