---
name: tres-onboarding
description: >
  End-to-end onboarding of a new entity, customer, or account into TRES Finance.
  Orchestrates 8 steps in order: wallet upload, data collection (commit), balance
  validation, reconciliation, cost basis, export unidentified addresses, import contacts,
  and rollup rules. Trigger ONLY when the user explicitly wants to onboard a new entity,
  customer, or account, e.g. "onboard a new entity", "onboard new customer", "start
  onboarding for [name]", "set up a new account in TRES", "run the full onboarding flow",
  "I need to onboard [company name]", "new entity onboarding". Do NOT trigger for
  individual tasks, which have their own dedicated skills. When onboarding is not
  mentioned, route "add wallets" to tres-wallets-upload, "validate balances" to
  tres-asset-balance-validation, and "run a commit" to tres-data-collection-commit.
  Only trigger when the user wants the full pipeline.
compatibility: "Requires TRES Finance MCP connector and all sub-skills listed below"
---

# TRES Finance — Full Entity Onboarding

Orchestrate the complete onboarding of a new entity, customer, or account into TRES Finance.
This skill contains no low-level logic of its own. It drives the user through 8 sequential
steps and invokes the dedicated skill for each one. Think of it as a conductor that keeps
the onboarding moving while each sub-skill handles the details.

---

## Before You Start

**No visualizations for input gathering.** Do NOT use show_widget, HTML widgets, interactive
forms, AskUserQuestion widgets, or any other visualization tool when collecting initial context
or presenting the onboarding roadmap. Ask all questions and present the roadmap as plain text
in the chat: building a widget just to ask for a name and a wallet list adds unnecessary
latency. Visualizations are fine later when an individual sub-skill needs them (e.g., balance
validation dashboards, reconciliation gap tables), but the onboarding kick-off and step
transitions must be text-only.

1. **Confirm intent.** The user must have explicitly requested a full onboarding (new entity,
   new customer, new account). If the request is ambiguous, ask: "Are you looking to run the
   full onboarding flow for a new entity, or do you just need help with a specific step
   (like uploading wallets or validating balances)?"

2. **Collect context.** Ask the user in plain text (no widgets, no forms) for:
   - The entity/customer/account name
   - Any wallets or exchange accounts they already have ready (file, list, etc.)
   - Whether they have a target date in mind for the onboarding

3. **Present the roadmap.** Before starting Step 1, show it as plain text in the chat
   (not as an HTML widget or visualization) so the user knows what to expect.
   Use something like:

   > Here's the onboarding roadmap for **[Entity Name]**:
   >
   > 1. **Upload Wallets** — Add on-chain wallets and/or exchange accounts
   > 2. **Data Collection (Commit)** — Pull on-chain data for the uploaded wallets
   > 3. **Validate Balances** — Cross-check TRES balances against on-chain sources
   > 4. **Reconciliation** — Review and resolve any balance gaps
   > 5. **Cost Basis** — Configure and run cost basis calculation
   > 6. **Export Unidentified Addresses** — Extract 3rd-party addresses from transactions
   > 7. **Import Contacts** — Label and import the identified addresses back into TRES
   > 8. **Rollup Rules** — Set up transaction aggregation for high-volume wallets
   >
   > We'll go through each step together. Ready to start?
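
The intent check in item 1 can be sketched as a small router. This is a minimal sketch,
assuming plain substring matching: the skill names and phrases come from this skill's
description, while `route_request` and the matching approach are hypothetical stand-ins for
the judgment the agent applies to the user's wording.

```python
from typing import Optional

# Fragments of the trigger phrases that signal a full onboarding.
FULL_ONBOARDING_HINTS = ("onboard", "set up a new account")

# Single-task phrases and the dedicated skill each one belongs to.
SINGLE_TASK_SKILLS = {
    "add wallets": "tres-wallets-upload",
    "validate balances": "tres-asset-balance-validation",
    "run a commit": "tres-data-collection-commit",
}


def route_request(message: str) -> Optional[str]:
    """Hypothetical router: return a skill name, or None if the request is ambiguous."""
    text = message.lower()
    # An explicit onboarding request wins even if it also mentions a single task.
    if any(hint in text for hint in FULL_ONBOARDING_HINTS):
        return "tres-onboarding"
    for phrase, skill in SINGLE_TASK_SKILLS.items():
        if phrase in text:
            return skill
    # No match: ask the clarifying question instead of guessing.
    return None
```

Returning `None` for unmatched requests keeps the default on the safe side: the agent asks
rather than launching all 8 steps.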

---

## The Onboarding Pipeline

Work through the steps in order. After each one, briefly summarize what was accomplished
and ask the user whether they're ready to move on. If a step isn't relevant (e.g., no
high-volume wallets need rollup rules), the user can skip it.

**Important:** For each step, invoke the corresponding skill by name, read its SKILL.md,
and follow its instructions. The sub-skill handles all the details; your job is to move
between steps and keep the user aware of where they are in the flow.
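
The invoke, summarize, and confirm loop can be sketched as follows. The step titles and skill
names are the ones used in this pipeline; `run_onboarding`, its three callbacks, and the
`"done"`/`"skipped"` status values are hypothetical names introduced for illustration.

```python
from typing import Callable, Dict

STEPS = [
    ("Upload Wallets", "tres-wallets-upload"),
    ("Data Collection (Commit)", "tres-data-collection-commit"),
    ("Validate Balances", "tres-asset-balance-validation"),
    ("Reconciliation", "tres-recon-gaps"),
    ("Cost Basis", "tres-cost-basis"),
    ("Export Unidentified Addresses", "tres-export-3rd-party-contacts"),
    ("Import Contacts", "tres-import-contacts"),
    ("Rollup Rules", "tres-rollup-rules"),
]


def run_onboarding(
    invoke_skill: Callable[[str], str],        # hypothetical: runs a sub-skill, returns a summary
    should_skip: Callable[[int], bool],        # hypothetical: user chose to skip this step
    ready_to_continue: Callable[[str], bool],  # hypothetical: shows the summary, asks to move on
) -> Dict[int, str]:
    """Run the steps in order and record what happened to each step reached."""
    status: Dict[int, str] = {}
    for number, (title, skill) in enumerate(STEPS, start=1):
        if should_skip(number):
            status[number] = "skipped"
            continue
        summary = invoke_skill(skill)
        status[number] = "done"
        # Pause if the user is not ready; later steps stay unrecorded.
        if number < len(STEPS) and not ready_to_continue(f"{title}: {summary}"):
            break
    return status
```

The loop holds no TRES-specific logic; everything domain-related sits behind `invoke_skill`.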

### Step 1: Upload Wallets
**Skill:** `tres-wallets-upload`

Invoke the tres-wallets-upload skill. It guides the user through adding their on-chain
wallets and/or exchange accounts to TRES. Once they are created, confirm with the user how
many were added, then proceed.

**Transition:** "Wallets are uploaded. Next, we'll collect on-chain data for them."

---

### Step 2: Data Collection (Commit)
**Skill:** `tres-data-collection-commit`

Invoke the tres-data-collection-commit skill. This triggers on-chain data collection for
the wallets that were just uploaded. The commit may take some time depending on the number
of wallets and their history.
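
One way to decide whether to report the commit as in progress or complete is to poll with a
timeout. The sub-skill exits after triggering the commit and does not wait in v1; its notes
describe waiting as a future enhancement that polls `internalAccount.status` until every
targeted wallet is back to `READY` and `lastSyncedAt` is newer than the trigger time. A minimal
sketch: `wait_for_commit`, the `is_complete` callback, and the default timings are this
example's own.

```python
import time
from typing import Callable


def wait_for_commit(
    is_complete: Callable[[], bool],  # True once every targeted wallet is READY and lastSyncedAt is newer than the trigger time
    timeout_s: float = 600.0,         # example default, not a TRES value
    interval_s: float = 15.0,         # example default, not a TRES value
) -> bool:
    """Return True if the commit finished before the timeout, False if still running."""
    deadline = time.monotonic() + timeout_s
    while True:
        if is_complete():
            return True
        if time.monotonic() >= deadline:
            return False
        time.sleep(interval_s)
```

A `False` result does not mean failure; it means the user should hear that collection is
still in progress.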

**Transition:** "Data collection is [in progress / complete]. Next, let's validate that the
balances TRES pulled match what's actually on-chain."

---

### Step 3: Validate Balances
**Skill:** `tres-asset-balance-validation`

Invoke the tres-asset-balance-validation skill. This compares TRES balances against DeBank
(for EVM wallets) and generates a discrepancy report. Review any issues with the user.
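
To help read the discrepancy report, here is a sketch of what a per-asset comparison amounts
to. It assumes both sides are available as asset-to-amount mappings for one wallet;
`find_discrepancies` and the tolerance are hypothetical, and the sub-skill's own matching
rules may differ.

```python
from decimal import Decimal
from typing import Dict


def find_discrepancies(
    tres: Dict[str, Decimal],
    reference: Dict[str, Decimal],
    tolerance: Decimal = Decimal("0.000001"),  # assumed dust threshold
) -> Dict[str, Decimal]:
    """Hypothetical helper: map each mismatched asset to (TRES amount - reference amount)."""
    issues: Dict[str, Decimal] = {}
    # Use the union of assets so a token missing on either side is still reported.
    for asset in sorted(tres.keys() | reference.keys()):
        diff = tres.get(asset, Decimal(0)) - reference.get(asset, Decimal(0))
        if abs(diff) > tolerance:
            issues[asset] = diff
    return issues
```

`Decimal` avoids the binary rounding noise that floats would add to token amounts.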

**Transition:** "Balance validation is done. Let's move on to reconciliation to close any
remaining gaps."

---

### Step 4: Reconciliation
**Skill:** `tres-recon-gaps`

Invoke the tres-recon-gaps skill. It fetches and displays reconciliation gap data and
helps the user resolve discrepancies between on-chain and book balances. If there are no
gaps, tell the user and move on.

**Transition:** "Reconciliation is squared away. Now let's set up cost basis calculation."

---

### Step 5: Cost Basis
**Skill:** `tres-cost-basis`

Invoke the tres-cost-basis skill. It walks through strategy selection if needed, triggers
the cost basis calculation, and surfaces per-asset results. It also covers reevaluations,
spec-ID rules, and related cost basis operations. Review any financial issues it reports
(negative balances, missing fiat prices) with the user.
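
The two issue types can be illustrated on a single asset. This sketch assumes a
chronologically ordered list of `(amount, fiat_price)` movements with outflows negative;
that data shape and `find_financial_issues` are hypothetical, not the TRES data model.

```python
from decimal import Decimal
from typing import List, Optional, Tuple


def find_financial_issues(
    movements: List[Tuple[Decimal, Optional[Decimal]]],  # assumed shape: (amount, fiat price)
) -> List[Tuple[int, str]]:
    """Hypothetical helper: return (movement index, issue) pairs for one asset."""
    balance = Decimal(0)
    issues: List[Tuple[int, str]] = []
    for index, (amount, fiat_price) in enumerate(movements):
        balance += amount
        # More units have left than the recorded inflows account for.
        if balance < 0:
            issues.append((index, "negative balance"))
        # Without a price, the movement has no fiat value to use in the calculation.
        if fiat_price is None:
            issues.append((index, "missing fiat price"))
    return issues
```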

**Transition:** "Cost basis is configured and running. Next, let's identify the external
addresses your wallets have been interacting with."

---

### Step 6: Export Unidentified Addresses
**Skill:** `tres-export-3rd-party-contacts`

Invoke the tres-export-3rd-party-contacts skill. It extracts all unidentified external
addresses from the entity's transactions and exports them as an XLSX workbook. The user
then reviews the workbook and labels each address with its owner.
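
A minimal sketch of what "unidentified" could mean here, assuming it covers any address that
is neither one of the entity's wallets nor an existing contact. That definition, the
`(from, to)` pair shape, and both function names are assumptions for illustration.

```python
from typing import Iterable, List, Tuple


def normalize(address: str) -> str:
    """Hypothetical helper: lowercase 0x hex addresses, leave other formats untouched."""
    return address.lower() if address.startswith("0x") else address


def unidentified_addresses(
    transfers: Iterable[Tuple[str, str]],  # assumed shape: (from address, to address)
    own_wallets: Iterable[str],
    contacts: Iterable[str],
) -> List[str]:
    """Hypothetical helper: list addresses seen in transfers that are not yet known."""
    known = {normalize(a) for a in own_wallets} | {normalize(a) for a in contacts}
    seen = {normalize(a) for pair in transfers for a in pair}
    return sorted(seen - known)
```

Only `0x` addresses are lowercased: EVM addresses differ in case only for checksumming,
while Base58 formats are case-sensitive.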

**Transition:** "The unidentified addresses have been exported. Once you've labeled them,
we'll import them back as contacts. If you need time to fill in the names, we can pause
here and come back to the next step later — just say 'continue onboarding' when ready."

**Note:** The user reviews and fills in this step's output offline, so offer to pause the
onboarding here and resume later. If the user prefers to continue immediately and label
contacts later, skip Step 7 and go to Step 8.

---

### Step 7: Import Contacts
**Skill:** `tres-import-contacts`

Invoke the tres-import-contacts skill. This reads the user's labeled contacts file and
imports the address-to-name mappings into the TRES address book.
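
A partly labeled file is likely, so it helps to separate rows that are ready to import from
rows still missing a name. A minimal sketch for rows already read into (address, name)
pairs; `split_contacts` is hypothetical.

```python
from typing import Dict, Iterable, List, Optional, Tuple


def split_contacts(
    rows: Iterable[Tuple[Optional[str], Optional[str]]],
) -> Tuple[Dict[str, str], List[str]]:
    """Hypothetical helper: return (address-to-name mappings, addresses still unlabeled)."""
    labeled: Dict[str, str] = {}
    unlabeled: List[str] = []
    for raw_address, raw_name in rows:
        # Empty cells may be None.
        address = (raw_address or "").strip()
        name = (raw_name or "").strip()
        if not address:
            continue  # ignore rows with no address
        if name:
            labeled[address] = name
        else:
            unlabeled.append(address)
    return labeled, unlabeled
```

Reporting the unlabeled count lets the user decide whether to import now or finish labeling
first.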

**Transition:** "Contacts are imported! Last step — let's set up rollup rules for any
high-volume wallets."

---

### Step 8: Rollup Rules
**Skill:** `tres-rollup-rules`

Invoke the tres-rollup-rules skill. This helps the user identify wallets with high
transaction volume and create daily or monthly rollup rules to consolidate small
sub-transactions (gas fees, staking rewards, etc.) into cleaner aggregated entries.

If no wallets need rollup rules, skip this step.
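
To explain the effect of a rollup rule to the user, the daily or monthly aggregation can be
sketched as a group-and-sum. The sketch groups by wallet, asset, and direction, and takes a
`DAY` or `MONTH` interval; `roll_up` is the example's own helper.

```python
from collections import defaultdict
from datetime import date
from decimal import Decimal
from typing import DefaultDict, Dict, Iterable, Tuple

# Sample shape: (wallet, asset, direction, day, amount); direction is INFLOW or OUTFLOW
Entry = Tuple[str, str, str, date, Decimal]
Key = Tuple[str, str, str, str]


def roll_up(entries: Iterable[Entry], interval: str) -> Dict[Key, Decimal]:
    """Hypothetical helper: sum entries per wallet, asset, direction, and period."""
    if interval not in ("DAY", "MONTH"):
        raise ValueError("interval must be 'DAY' or 'MONTH'")
    totals: DefaultDict[Key, Decimal] = defaultdict(Decimal)
    for wallet, asset, direction, day, amount in entries:
        period = day.isoformat() if interval == "DAY" else day.strftime("%Y-%m")
        totals[(wallet, asset, direction, period)] += amount
    return dict(totals)
```

Keeping asset and direction in the key prevents inflows and outflows, or amounts in
different tokens, from being summed into one entry.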

---

## Completion

Once all steps are done (or skipped where appropriate), wrap up with a summary:

> **Onboarding complete for [Entity Name]!**
>
> Here's what we accomplished:
> - Uploaded X wallets across Y networks
> - Collected on-chain data
> - Validated balances (note any outstanding issues)
> - Reconciled gaps (note status)
> - Configured cost basis strategy: [strategy]
> - Exported and imported Z contacts
> - Set up N rollup rules
>
> The entity is ready to go in TRES Finance.

---

## Handling Interruptions and Resumption

The user may need to pause and come back later, especially between Steps 6 and 7, where they
label contacts offline. Keep track of which step was last completed. If the user returns
and says something like "continue onboarding" or "where were we with onboarding
[entity]?", pick up from the next incomplete step.
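
Finding the resume point can be sketched as a scan over per-step status. This assumes
progress is kept as a step-number-to-status mapping; `next_step` and the `"done"` and
`"skipped"` values are hypothetical.

```python
from typing import Dict, Optional


def next_step(status: Dict[int, str], total_steps: int = 8) -> Optional[int]:
    """Hypothetical helper: first step neither done nor skipped, or None if finished."""
    for number in range(1, total_steps + 1):
        # Assumed status values; anything else (or no entry) counts as incomplete.
        if status.get(number) not in ("done", "skipped"):
            return number
    return None
```

Recording skips explicitly means a resumed session does not offer a step the user already
declined.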

## Skipping Steps

The user can skip any step if it's not relevant. For example:
- No EVM wallets → skip balance validation (Step 3)
- No gaps → nothing to resolve, so reconciliation (Step 4) completes quickly
- No need for contacts right now → skip Steps 6-7
- No high-volume wallets → skip rollup rules (Step 8)

Always respect the user's choice and move to the next step.
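
The example conditions can be sketched as suggestions for the agent to offer. The step
numbers come from the list; `suggested_skips` and its parameter names are hypothetical.

```python
from typing import Set


def suggested_skips(
    has_evm_wallets: bool,
    wants_contacts_now: bool,
    has_high_volume_wallets: bool,
) -> Set[int]:
    """Hypothetical helper: steps worth offering to skip. The user makes the final call."""
    skips: Set[int] = set()
    if not has_evm_wallets:
        skips.add(3)          # balance validation compares EVM wallets against DeBank
    if not wants_contacts_now:
        skips.update({6, 7})  # export and import of contacts
    if not has_high_volume_wallets:
        skips.add(8)          # rollup rules
    return skips
```

Step 4 is left out because the list says that with no gaps, reconciliation completes
quickly.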
