---
name: tres-recon-gaps
description: >
  Query, display, and resolve reconciliation gaps from the TRES Finance MCP connector.
  Trigger this skill ONLY when the user explicitly asks to view or close reconciliation
  gaps, for example: "show me the reconciliation gaps", "close the recon gaps", "view gaps
  for today", "plug the reconciliation gaps for ETH", "fix the gaps for USDC and BTC".
  Do NOT trigger for general balance queries, transaction history, or ledger browsing.
  Covers the full workflow: confirming the target date, optionally filtering by asset,
  fetching gap data, enriching it with fiat values and on-chain balances, and rendering an
  HTML dashboard where each gap row has copy-prompt buttons (Plug / Auto-fill). Clicking a
  button copies a ready-to-paste Claude prompt for that gap; the user pastes it into the chat
  and Claude executes the action. Ends with a data collect once the user is done.
compatibility: "Requires TRES Finance MCP connector"
---

# TRES Reconciliation Gaps Skill

End-to-end workflow for surfacing, analyzing, and resolving reconciliation gaps in TRES Finance.

---

## Pre-flight: confirm date and asset scope

**Before fetching any data**, confirm two things with the user:

### 1. Target date

The reconciliation queries are scoped to a specific date (the `endDate` parameter).

- If the user **explicitly stated a date** — use it.
- If the user **did not mention a date** — assume today's date and inform them:
  > "I'll fetch reconciliation gaps for today (YYYY-MM-DD). Let me know if you want a different date."

Use ISO format `YYYY-MM-DD` throughout.
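
A minimal sketch of the date rule, assuming "today" means the local calendar date rather than UTC. The helper name `resolveEndDate` and the `defaulted` flag are hypothetical.

```js
// Hypothetical helper: use the user's date if given, otherwise today's date.
function resolveEndDate(userDate, now = new Date()) {
  if (userDate) {
    // Checks the shape only; it does not reject impossible dates such as 2026-13-40.
    if (!/^\d{4}-\d{2}-\d{2}$/.test(userDate)) {
      throw new Error(`Expected YYYY-MM-DD, got "${userDate}"`);
    }
    return { endDate: userDate, defaulted: false };
  }
  // Assumption: "today" is the local date. toISOString() would return the UTC date.
  const pad = (n) => String(n).padStart(2, "0");
  const endDate = `${now.getFullYear()}-${pad(now.getMonth() + 1)}-${pad(now.getDate())}`;
  return { endDate, defaulted: true };
}
```

When `defaulted` is `true`, tell the user which date was assumed.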

### 2. Asset filter (optional)

- If the user **named specific assets** (e.g. "for ETH and USDC", "just BTC") — note them. After fetching, filter the results to only those `asset.symbol` values before displaying.
- If the user **did not specify assets** — fetch and display all gaps.

---

## Step 1 — Fetch reconciliation gaps

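Use the `reconciliation` query. Always pass the confirmed `endDate`. Fetch up to 200 rows at a time; if `totalCount` is larger, repeat the query with a higher `offset` until all rows are retrieved.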

```graphql
query GetReconciliationGaps($limit: Int, $offset: Int, $endDate: Date) {
  reconciliation(limit: $limit, offset: $offset, endDate: $endDate) {
    totalCount
    results {
      id
      amount
      calculatedBalance
      state
      status
      gap
      belongsTo {
        id
        name
        identifier
      }
      asset {
        key
        identifier
        symbol
        platform
      }
      pendingTransactionsCount
      pendingTransactionsTotalAmount
    }
  }
}
```

Variables: `{"limit": 200, "offset": 0, "endDate": "<confirmed-date>"}`

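> Note: `gap` = `calculatedBalance − historicalBalance`, where `calculatedBalance` is the ledger balance and `historicalBalance` is the on-chain balance (fetched in Step 2). A positive gap means the ledger holds *more* than the chain; a negative gap means it holds *less*.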

If the user requested specific assets, filter the results now: keep only rows where `asset.symbol` matches the requested symbols (case-insensitive).
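
A short sketch of that filter (the name `filterByAssets` is hypothetical). An empty request list is treated as "show all gaps", as in the pre-flight step.

```js
// Hypothetical helper: keep rows whose asset.symbol is in the requested list.
function filterByAssets(rows, requestedSymbols = []) {
  if (requestedSymbols.length === 0) return rows; // no filter requested
  // Upper-case both sides so the match is case-insensitive.
  const wanted = new Set(requestedSymbols.map((s) => s.toUpperCase()));
  return rows.filter((row) => wanted.has((row.asset.symbol ?? "").toUpperCase()));
}
```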

---

## Step 2 — Enrich with fiat values and on-chain balances

Take all IDs from the (filtered) Step 1 results and query `assetBalance`, in batches of up to 200 IDs so that no rows are cut off by `limit`:

```graphql
query GetAssetBalancesWithFiat($ids: [String], $limit: Int, $currency: String) {
  assetBalance(id_In: $ids, limit: $limit, currency: $currency, excludeUnderDelegation: true) {
    totalCount
    results {
      id
      calculatedBalance
      historicalBalance
      reconciliation
      fiatValue {
        value
        unitPrice
        fiatCurrency
      }
      belongsTo {
        id
        name
        identifier
      }
      asset {
        key
        symbol
        platform
        identifier
      }
    }
  }
}
```

Variables: `{"currency": "usd", "ids": ["<id1>", "<id2>", ...], "limit": 200}`

**Important**: `id_In` expects `[String]`, not `[ID]`.

Compute for each row:
```
fiatGap = reconciliation (token gap) × fiatValue.unitPrice
```
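
The pending-transaction fields come only from Step 1 and the prices only from Step 2, so the two result sets need to be joined on `id`. A minimal sketch; `enrichRows` and the `tokenGap` field are hypothetical names.

```js
// Hypothetical helper: join Step 1 rows with Step 2 rows and compute fiatGap.
function enrichRows(gapRows, balanceRows) {
  const balanceById = new Map(balanceRows.map((b) => [String(b.id), b]));
  return gapRows.map((row) => {
    const balance = balanceById.get(String(row.id));
    // Prefer assetBalance.reconciliation; fall back to the Step 1 `gap`.
    const tokenGap = Number(balance?.reconciliation ?? row.gap);
    const unitPrice = Number(balance?.fiatValue?.unitPrice ?? 0);
    return {
      ...row,
      calculatedBalance: Number(balance?.calculatedBalance ?? row.calculatedBalance),
      historicalBalance: balance ? Number(balance.historicalBalance) : null,
      tokenGap,
      // null marks "no price", so the row is not shown as a $0.00 gap.
      fiatGap: unitPrice === 0 ? null : tokenGap * unitPrice,
    };
  });
}
```

For example, a token gap of `-0.5` at a unit price of `2000` gives a `fiatGap` of `-1000`.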

---

## Step 3 — Display: always render the HTML dashboard

**Always** generate a standalone `.html` file as the primary output — do not fall back to an inline widget.

Read `references/html-template-notes.md` for the full visual spec (fonts, colors, layout, column widths, modal behavior, API call mechanism).

Key requirements for the generated file:
- Dark financial dashboard aesthetic (spec in reference file)
- Sticky header showing the **target date** and a refresh timestamp badge
- 5 summary metric cards: net fiat gap, positive gap count, negative gap count, asset group count, pending tx count
- If an **asset filter** was applied, show a visible filter badge in the toolbar (e.g. `Filtered: ETH, USDC`)
- Search + direction filter + platform filter toolbar
- Asset-grouped collapsible sections, sorted by absolute net fiat gap descending
- Full column set per row — last column has two copy-prompt buttons: **↳ Plug** (blue) and **⟳ Auto-fill** (purple)
- Clicking either button copies a ready-to-paste prompt to clipboard and shows a toast: "Prompt copied — paste it in the Claude chat to resolve this gap."
- **No HTTP requests** — the HTML is a pure display interface; all mutations happen in Claude after the user pastes the prompt
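
The five summary cards can be computed in one pass. This sketch assumes each row carries a numeric `tokenGap` and a `fiatGap` that is `null` when unpriced (the row shape and `summarize` are hypothetical), and it counts positive and negative gaps by the token gap's sign so unpriced rows are still counted.

```js
// Hypothetical helper: values for the five summary metric cards.
function summarize(rows) {
  const summary = { netFiatGap: 0, positiveCount: 0, negativeCount: 0, pendingTxCount: 0 };
  const symbols = new Set();
  for (const row of rows) {
    summary.netFiatGap += row.fiatGap ?? 0; // unpriced rows add nothing to the total
    // Assumption: direction counts follow the token gap's sign.
    if (row.tokenGap > 0) summary.positiveCount += 1;
    else if (row.tokenGap < 0) summary.negativeCount += 1;
    summary.pendingTxCount += row.pendingTransactionsCount ?? 0;
    symbols.add(row.asset.symbol);
  }
  return { ...summary, assetGroupCount: symbols.size };
}
```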

After generating the file, present it to the user with `present_files`.

---

## Step 4 — Actions (plug-once and auto-fill)

The user triggers actions by copying a prompt from the HTML dashboard and pasting it into the Claude chat. When Claude receives one of these prompts, execute the corresponding mutation immediately — no further confirmation needed (the user already chose the action in the dashboard).
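
`references/html-template-notes.md` defines the two prompt formats, and both prompts are fully self-contained. A possible dashboard-side sketch follows; `buildPlugPrompt`, `buildAutoFillPrompt`, `copyPrompt`, and the `showToast` callback are hypothetical names.

```js
// Plug prompt (one-liner), in the format from references/html-template-notes.md.
function buildPlugPrompt({ name, shortAddress, symbol, platform, direction, amount, fiat }) {
  return `Please plug the reconciliation gap for wallet "${name}" (${shortAddress}), asset ${symbol} on ${platform}. Direction: ${direction}, amount: ${amount} (${fiat}).`;
}

// Auto-fill prompt (one-liner), in the format from references/html-template-notes.md.
function buildAutoFillPrompt({ name, shortAddress, symbol, platform }) {
  return `Please create an auto gap-fill rule for wallet "${name}" (${shortAddress}), asset ${symbol} on ${platform}, with a daily interval.`;
}

// Copies the prompt and shows the toast. Makes no HTTP requests.
// showToast(message) is defined elsewhere in the dashboard.
async function copyPrompt(prompt, showToast, clipboard = navigator.clipboard) {
  await clipboard.writeText(prompt);
  showToast("Prompt copied \u2014 paste it in the Claude chat to resolve this gap.");
}
```

`navigator.clipboard.writeText` can reject (for example, when the browser denies clipboard access), so the button handler should catch that case and display the prompt for manual copying.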

### One-time plug (`createPlug`)

```graphql
mutation CreatePlug(
  $hash: String!
  $platform: Platform!
  $timestamp: DateTime!
  $belongsToId: ID!
  $assetId: ID!
  $assetIdentifier: String!
  $amount: Float!
  $direction: Direction!
  $thirdPartyIdentifier: String!
) {
  createPlug(
    hash: $hash
    platform: $platform
    timestamp: $timestamp
    belongsToId: $belongsToId
    assetId: $assetId
    assetIdentifier: $assetIdentifier
    amount: $amount
    direction: $direction
    thirdPartyIdentifier: $thirdPartyIdentifier
  ) {
    transaction { id identifier platform timestamp }
  }
}
```

**Variable mapping:**

| Field | Value |
|---|---|
| `hash` | `plug_<assetId>_<walletId>_<timestamp_ms>` |
| `platform` | `asset.platform` |
| `timestamp` | `new Date().toISOString()` |
| `belongsToId` | `belongsTo.id` |
| `assetId` | `asset.key` |
| `assetIdentifier` | `asset.identifier` (use `"native"` for native assets like ETH/AVAX) |
| `amount` | `Math.abs(gap)` |
| `direction` | `gap > 0 ? "INFLOW" : "OUTFLOW"` |
| `thirdPartyIdentifier` | `belongsTo.identifier` (wallet address) |
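
A sketch of this mapping for one row (`buildPlugVariables` and `isNative` are hypothetical names). It derives `direction` from the sign of `gap`, as in the table. It uses `belongsTo.id` for `<walletId>`, and the caller passes `isNative` for native assets like ETH/AVAX.

```js
// Hypothetical helper: build createPlug variables from one enriched row.
function buildPlugVariables(row, isNative, now = new Date()) {
  const { asset, belongsTo, gap } = row;
  if (gap === 0) {
    throw new Error("Nothing to plug: zero gap");
  }
  return {
    // belongsTo.id fills <walletId> in the hash.
    hash: `plug_${asset.key}_${belongsTo.id}_${now.getTime()}`,
    platform: asset.platform,
    timestamp: now.toISOString(),
    belongsToId: belongsTo.id,
    assetId: asset.key,
    // Use "native" for native assets like ETH/AVAX.
    assetIdentifier: isNative ? "native" : asset.identifier,
    amount: Math.abs(gap),
    direction: gap > 0 ? "INFLOW" : "OUTFLOW",
    thirdPartyIdentifier: belongsTo.identifier,
  };
}
```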

### Auto gap-fill rule (`createReconciliationGapFillRule`)

```graphql
mutation CreateGapFillRule(
  $name: String!
  $assetId: String!
  $internalAccountId: Int!
  $interval: Interval!
  $startDate: Date!
  $endDate: Date!
) {
  createReconciliationGapFillRule(
    name: $name
    assetId: $assetId
    internalAccountId: $internalAccountId
    interval: $interval
    startDate: $startDate
    endDate: $endDate
  ) {
    success
    message
    ruleId
  }
}
```

**Variable mapping:**

| Field | Value |
|---|---|
| `name` | User-editable rule name (pre-filled: `Auto gap-fill · <asset> · <wallet>`) |
| `assetId` | `asset.key` |
| `internalAccountId` | `parseInt(belongsTo.id, 10)` (must be `Int!`, not a string) |
| `interval` | `DAILY` / `WEEKLY` / `MONTHLY` |
| `startDate` | ISO date string, e.g. `"2026-04-07"` |
| `endDate` | ISO date string (default: 2 years from today) |
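
The same mapping as a sketch, with the default `endDate` filled in. The helper name is hypothetical; it uses `belongsTo.name` for `<wallet>` in the rule name, takes `startDate` from the caller, and sets `interval` to `DAILY`, as the dashboard's Auto-fill prompt asks for a daily interval.

```js
// Hypothetical helper: build createReconciliationGapFillRule variables.
// `today` and `startDate` are YYYY-MM-DD strings.
function buildGapFillRuleVariables(row, today, startDate, overrides = {}) {
  const internalAccountId = parseInt(row.belongsTo.id, 10);
  if (!Number.isInteger(internalAccountId)) {
    throw new Error(`belongsTo.id is not numeric: ${row.belongsTo.id}`);
  }
  // Default end date: two years from today, computed in UTC to avoid timezone shifts.
  const end = new Date(`${today}T00:00:00Z`);
  end.setUTCFullYear(end.getUTCFullYear() + 2);
  return {
    // belongsTo.name fills <wallet>.
    name: `Auto gap-fill · ${row.asset.symbol} · ${row.belongsTo.name}`,
    assetId: row.asset.key,
    internalAccountId,
    interval: "DAILY", // as in the Auto-fill prompt; WEEKLY and MONTHLY are also valid
    startDate,
    endDate: end.toISOString().slice(0, 10),
    ...overrides, // user edits, e.g. a custom name or interval
  };
}
```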

---

## Step 5 — Run data collect after plugs are done

Once the user indicates they are **finished adding plugs** (e.g. "done", "that's all", "looks good"), run a data collect to sync the updated state.

Use the `triggerDataCollect` mutation (if it is not available under that name, introspect the schema with `get_schema_summary` to find the equivalent):

```graphql
mutation TriggerDataCollect {
  triggerDataCollect {
    success
    message
  }
}
```

Once the mutation returns successfully, inform the user:
> "Data collect triggered — TRES will now sync the latest on-chain balances. The reconciliation gaps should update shortly."

---

## Grouping and sorting logic

**Default grouping: by asset symbol**
- Group all rows sharing the same `asset.symbol` into one group
- Net fiat gap shown per group header
- Sort groups by absolute net fiat gap descending
- Sort rows within each group by absolute fiat gap descending

**Alternative: group by wallet** (if user requests it)
- Group by `belongsTo.identifier`
- Same sorting logic

Always order by **fiat gap**, not token gap.
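
Both groupings can share one function that takes the grouping key as a parameter. A minimal sketch (`groupRows` and `keyOf` are hypothetical names), assuming unpriced rows have `fiatGap: null` and rank as zero.

```js
// Hypothetical helper: group rows, then sort groups and rows by absolute fiat gap.
function groupRows(rows, keyOf = (row) => row.asset.symbol) {
  const groups = new Map();
  for (const row of rows) {
    const key = keyOf(row);
    if (!groups.has(key)) groups.set(key, []);
    groups.get(key).push(row);
  }
  // Assumption: a null fiatGap (no price) ranks as 0.
  const fiat = (row) => row.fiatGap ?? 0;
  return [...groups]
    .map(([key, members]) => ({
      key,
      netFiatGap: members.reduce((sum, row) => sum + fiat(row), 0),
      rows: members.sort((a, b) => Math.abs(fiat(b)) - Math.abs(fiat(a))),
    }))
    .sort((a, b) => Math.abs(b.netFiatGap) - Math.abs(a.netFiatGap));
}
```

For wallet grouping, call `groupRows(rows, (row) => row.belongsTo.identifier)`. Because groups rank by *net* gap, large offsetting gaps in one group (for example `+500` and `-450`) can place it below a group with a single smaller gap.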

---

## Number formatting conventions

```
// Fiat values
≥ $1M  → "$X.XXXM"
≥ $1K  → "$X.XXK"
< $1K  → "$X.XX"

// Token quantities
≥ 1B   → "X.XXXB"
≥ 1M   → "X.XXXM"
≥ 1K   → "X.XXXK"
< 1K   → up to 6 significant figures, trim trailing zeros

// Signs
Positive gaps: "+" prefix
Negative gaps: "−" (minus sign, not hyphen)
No sign:       absolute values (on-chain bal, calculated bal)
```
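
These rules could be written as the following sketch (function names are hypothetical). It picks the threshold from the absolute value and adds the sign separately; leaving an exact zero unsigned is an assumption.

```js
// Fiat magnitude without a sign.
function formatFiat(value) {
  const abs = Math.abs(value);
  if (abs >= 1e6) return `$${(abs / 1e6).toFixed(3)}M`;
  if (abs >= 1e3) return `$${(abs / 1e3).toFixed(2)}K`;
  return `$${abs.toFixed(2)}`;
}

// Token magnitude without a sign.
function formatToken(value) {
  const abs = Math.abs(value);
  if (abs >= 1e9) return `${(abs / 1e9).toFixed(3)}B`;
  if (abs >= 1e6) return `${(abs / 1e6).toFixed(3)}M`;
  if (abs >= 1e3) return `${(abs / 1e3).toFixed(3)}K`;
  // Up to 6 significant figures, no trailing zeros, no exponent notation.
  return abs.toLocaleString("en-US", { maximumSignificantDigits: 6, useGrouping: false });
}

// Adds the gap sign; null (no price) renders as the dash placeholder.
function formatGap(value, format) {
  if (value == null) return "\u2014";
  // U+2212 is the minus sign. Assumption: zero gets no sign.
  const sign = value > 0 ? "+" : value < 0 ? "\u2212" : "";
  return sign + format(value);
}
```

For example, `formatGap(-1500, formatFiat)` returns `"−$1.50K"` and `formatToken(12.3456789)` returns `"12.3457"`.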

---

## Common edge cases

| Situation | Handling |
|---|---|
| `unitPrice = 0` | Show "—" for fiat gap; token gap still displays |
| `historicalBalance` is negative | Display as-is; flag visually if extreme |
| `pendingTransactionsCount > 0` | Show amber warning badge — pending txs may reduce the gap once confirmed |
| Very large token gaps with tiny fiat value | Still show them; sorting by fiat gap places them near the bottom |
| `gap` field times out on large datasets | Use the `assetBalance.reconciliation` field instead (same value, more reliable) |
| Asset filter yields zero rows | Inform the user: "No gaps found for [assets] on [date]" |

---

## Key schema facts (verified)

- `reconciliation` query — has `endDate` parameter; returns `gap` and basic balance fields
- `assetBalance` query — returns `historicalBalance`, `reconciliation` (= gap), and `fiatValue { value, unitPrice }`; **prefer for enriched data**
- `assetBalance(id_In: [String])` — note `[String]` not `[ID]`
- `createPlug` — `belongsToId` is `ID!`, `assetId` is `ID!` (pass the asset key string)
- `createReconciliationGapFillRule` — `internalAccountId` is `Int!`; `assetId` is `String!`; `interval` is `Interval!` enum
- Platform enum values: `ETHEREUM`, `BASE`, `ARBITRUM`, `OPTIMISM`, `POLYGON`, `AVAX`, `AVALANCHE_P_CHAIN`, `MANTRA`, etc.
