# HTML Dashboard Template Notes

Reference for the standalone HTML output produced by the tres-recon-gaps skill.

## Visual design spec

**Theme:** Dark financial dashboard
- Background: `#0d0f12`
- Surface cards: `#13161b`
- Secondary surface: `#1a1e25`
- Borders: `rgba(255,255,255,0.07)` (default), `rgba(255,255,255,0.12)` (hover)
- Text primary: `#e8eaed`
- Text muted: `#8a919e`
- Text dim: `#555d6b`

**Accent colors (semantic):**
- Positive gap / INFLOW: `#4f8ef7` (blue)
- Negative gap / OUTFLOW: `#f7614f` (red)
- Auto-fill / purple actions: `#9d7fea`
- Pending warning: `#f5a623` (amber)
- Success toast: `#3ecf8e` (green)
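
The first two accents tie a gap's sign to a direction label and a color. A minimal sketch of that mapping; the helper name `gapStyle` is hypothetical, and rendering a zero gap in the dim text color is an assumption, since these notes do not cover that case.

```javascript
// Colors copied from the design spec.
const INFLOW_BLUE = "#4f8ef7";
const OUTFLOW_RED = "#f7614f";
const TEXT_DIM = "#555d6b";

// Hypothetical helper: map a signed gap to its direction label and color.
function gapStyle(gap) {
  if (gap > 0) return { direction: "INFLOW", color: INFLOW_BLUE };
  if (gap < 0) return { direction: "OUTFLOW", color: OUTFLOW_RED };
  // Assumption: a zero gap has no direction and is rendered dim.
  return { direction: null, color: TEXT_DIM };
}
```

Routing gap cells and group headers through one function like this keeps their colors from drifting apart.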

**Typography:**
- Display / headings: `Syne` (Google Fonts) — weight 600-700
- Body / UI: `DM Sans` — weight 300-500
- Numbers / addresses / mono: `IBM Plex Mono` — weight 400-500

All three fonts load from Google Fonts and fall back to `system-ui` if unavailable.
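
One possible way to keep the theme and font values in a single place is to emit them as CSS custom properties. The values come from the spec; the variable names, the trailing generic font families, and the `toRootCss` helper are assumptions for illustration.

```javascript
// Values come from the spec; the variable names are hypothetical.
const TOKENS = {
  bg: "#0d0f12",
  surface: "#13161b",
  "surface-2": "#1a1e25",
  border: "rgba(255,255,255,0.07)",
  "border-hover": "rgba(255,255,255,0.12)",
  text: "#e8eaed",
  "text-muted": "#8a919e",
  "text-dim": "#555d6b",
  // Assumption: a generic family follows system-ui as a last resort.
  "font-display": '"Syne", system-ui, sans-serif',
  "font-body": '"DM Sans", system-ui, sans-serif',
  "font-mono": '"IBM Plex Mono", system-ui, monospace',
};

// Hypothetical helper: render the tokens as a :root rule for the page's <style>.
function toRootCss(tokens) {
  const lines = Object.entries(tokens).map(
    ([name, value]) => `  --${name}: ${value};`
  );
  return `:root {\n${lines.join("\n")}\n}`;
}
```

Rules can then refer to `var(--surface)` or `var(--font-mono)`. Because `system-ui` is usually proportional, setting `font-variant-numeric: tabular-nums` on numeric cells may help digits stay aligned when the mono font fails to load.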

## Page structure

```
<sticky header>           logo + refresh timestamp badge
<main>
  <page title row>        "Reconciliation Gaps" + subtitle
  <summary cards>         5 metric cards in a grid
  <toolbar>               search input + 3 selects + item count pill
  <asset groups>          collapsible group blocks
    <group header>        avatar circle + name + platform list + net fiat + chevron
    <table>               8 columns (see column spec below)
</main>
<plug modal overlay>
<auto-fill modal overlay>
<toast>                   bottom-right notification
```

## Column spec (table)

| # | Header | Width | Alignment | Notes |
|---|--------|-------|-----------|-------|
| 1 | Wallet | 180px | left | name on top, short address below (clickable → copy) |
| 2 | Platform | 150px | left | badge pill with border |
| 3 | Fiat gap (USD) | 130px | right | blue/red color, signed |
| 4 | Token gap | 140px | right | blue/red color, signed |
| 5 | On-chain bal. | 140px | right | dim color, no sign |
| 6 | Calculated bal. | 140px | right | dim color, no sign |
| 7 | Pending txs | 110px | center | amber badge if > 0, else "—" |
| 8 | Actions | 190px | right | two copy-prompt buttons side by side |

Table min-width: 900px, so narrow viewports scroll horizontally instead of squeezing the columns.
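
The Notes column implies a few formatting rules (signed gaps, unsigned balances, a placeholder for zero pending transactions, a shortened address). A minimal sketch, assuming the `en-US` locale, up to 8 token decimals, and a 6+4 character short address; none of these details, nor the function names, are fixed by the spec.

```javascript
// Assumption: en-US locale. "exceptZero" prints an explicit + or - sign.
const fiatGapFormat = new Intl.NumberFormat("en-US", {
  style: "currency",
  currency: "USD",
  signDisplay: "exceptZero",
});

// Assumption: token amounts are displayed with at most 8 decimals.
const tokenGapFormat = new Intl.NumberFormat("en-US", {
  maximumFractionDigits: 8,
  signDisplay: "exceptZero",
});

// Balance columns show no sign. "never" prints neither + nor -.
const balanceFormat = new Intl.NumberFormat("en-US", {
  maximumFractionDigits: 8,
  signDisplay: "never",
});

// Hypothetical helpers, one per kind of cell.
const formatFiatGap = (value) => fiatGapFormat.format(value);
const formatTokenGap = (value) => tokenGapFormat.format(value);
const formatBalance = (value) => balanceFormat.format(value);

// Returns the badge text, or the dash placeholder when nothing is pending.
const formatPending = (count) => (count > 0 ? String(count) : "\u2014");

// Assumption: keep the first 6 and last 4 characters around an ellipsis.
function shortAddress(address) {
  if (address.length <= 10) return address;
  return `${address.slice(0, 6)}\u2026${address.slice(-4)}`;
}
```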

## Group header spec

```
[avatar] [name]           [N rows] [net fiat gap]  [▼]
         [platforms list]
```

- Avatar: 36×36px rounded rectangle, purple tint, 2-letter initials from asset symbol
- Net fiat gap: blue when positive, red when negative
- Chevron: rotates 180° when open; clicking anywhere on the header toggles the group
- Groups start **open** by default
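
Each header value can be derived from the flat list of gap rows. A minimal sketch, where rows carry `asset.symbol`, `asset.platform`, and a signed `fiatGap`, and groups are keyed by `asset.symbol`, assuming that the initials are the symbol's first two characters.

```javascript
// Hypothetical helper: collect rows into the data each group header needs.
function groupByAsset(rows) {
  const groups = new Map();
  for (const row of rows) {
    if (!groups.has(row.asset.symbol)) {
      groups.set(row.asset.symbol, {
        symbol: row.asset.symbol,
        // Assumption: initials are the first two characters of the symbol.
        initials: row.asset.symbol.slice(0, 2).toUpperCase(),
        rows: [],
        platforms: [],
        netFiatGap: 0,
        open: true, // groups start open by default
      });
    }
    const group = groups.get(row.asset.symbol);
    group.rows.push(row);
    if (!group.platforms.includes(row.asset.platform)) {
      group.platforms.push(row.asset.platform);
    }
    group.netFiatGap += row.fiatGap; // signed sum: opposite gaps offset
  }
  return [...groups.values()];
}

// Flip the open state and return the chevron rotation in degrees.
function toggleGroup(group) {
  group.open = !group.open;
  return group.open ? 180 : 0;
}
```

Because the net value is a signed sum, a group holding a +100 row and a -40 row shows +60 in blue even though one of its rows is red.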

## Action buttons (per row)

Each row has two buttons in the Actions column:

- **↳ Plug** (blue outline) — copies a ready-to-paste prompt for a one-time plug
- **⟳ Auto-fill** (purple outline) — copies a ready-to-paste prompt for a gap-fill rule

On click, the button copies its prompt to the clipboard, briefly changes its label to **"✓ Copied"**, and shows a toast at the bottom-right:

> **Prompt copied — paste it in the Claude chat to resolve this gap.**
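
The click sequence can be sketched as follows. `copyPrompt` and `showToast` are hypothetical names, and the 1500 ms reset delay, the failure message, and disabling the button while it shows the confirmation are assumptions. The clipboard is passed in; in the browser it would be `navigator.clipboard`.

```javascript
const COPIED_LABEL = "\u2713 Copied";
const TOAST_TEXT =
  "Prompt copied \u2014 paste it in the Claude chat to resolve this gap.";

// Hypothetical click handler. Resolves to true if the prompt was copied.
// Assumption: the label resets after 1500 ms.
async function copyPrompt(button, prompt, { clipboard, showToast, resetMs = 1500 }) {
  try {
    await clipboard.writeText(prompt);
  } catch {
    // Assumption: report failure instead of claiming the copy succeeded.
    showToast("Copy failed. Clipboard access is unavailable.");
    return false;
  }

  const originalLabel = button.textContent;
  button.textContent = COPIED_LABEL;
  // Assumption: disable the button so a second click cannot save
  // the "Copied" text as the original label.
  button.disabled = true;
  showToast(TOAST_TEXT);

  setTimeout(() => {
    button.textContent = originalLabel;
    button.disabled = false;
  }, resetMs);
  return true;
}
```

`navigator.clipboard` is only exposed in secure contexts and `writeText` can reject, so the success toast waits for the write to finish.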

### Prompt formats

**Plug prompt (one-liner):**
```
Please plug the reconciliation gap for wallet "<name>" (<short-address>), asset <symbol> on <platform>. Direction: <INFLOW/OUTFLOW>, amount: <amount> (<$fiat>).
```

**Auto-fill prompt (one-liner):**
```
Please create an auto gap-fill rule for wallet "<name>" (<short-address>), asset <symbol> on <platform>, with a daily interval.
```

Both prompts are self-contained: the user pastes one into the Claude chat, and Claude handles the rest.
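
The two templates can be filled from a row as in this sketch. Rows carry `belongsTo.name`, `asset.symbol`, `asset.platform`, `reconciliation` (the token gap), and `fiatGap`; the field name `shortAddress` is hypothetical. Amounts are written unsigned (the direction carries the sign).

```javascript
// Assumption: the fiat value is written as unsigned en-US dollars.
const usd = new Intl.NumberFormat("en-US", { style: "currency", currency: "USD" });

// The wallet/asset/platform phrase shared by both templates.
const describeTarget = (row) =>
  `wallet "${row.belongsTo.name}" (${row.shortAddress}), ` +
  `asset ${row.asset.symbol} on ${row.asset.platform}`;

// Hypothetical builder for the one-time plug prompt.
function plugPrompt(row) {
  const gap = row.reconciliation; // signed token gap
  const direction = gap > 0 ? "INFLOW" : "OUTFLOW";
  const amount = Math.abs(gap);
  const fiat = usd.format(Math.abs(row.fiatGap));
  return (
    `Please plug the reconciliation gap for ${describeTarget(row)}. ` +
    `Direction: ${direction}, amount: ${amount} (${fiat}).`
  );
}

// Hypothetical builder for the gap-fill rule prompt.
function autoFillPrompt(row) {
  return (
    `Please create an auto gap-fill rule for ${describeTarget(row)}, ` +
    `with a daily interval.`
  );
}
```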

## Behavior notes

- ESC key closes any open modal
- Clicking outside the modal (on the overlay) closes it
- Address cells: clicking copies the address to the clipboard and shows a toast
- Filters: search (text), direction (All/Positive/Negative), platform (options auto-populated with every platform)
- All filters update the "X items" count pill in real time
- The refresh timestamp in the header shows the time the page was loaded
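
The filter and modal rules above can be sketched as pure functions. The function and field names are hypothetical; which fields the search matches, using `fiatGap` for direction, combining filters with AND, and an "All" platform option are assumptions. Only the direction and platform selects are modeled.

```javascript
// Hypothetical helper. Assumption: a row must pass every active filter.
function applyFilters(rows, { search = "", direction = "All", platform = "All" } = {}) {
  const needle = search.trim().toLowerCase();
  return rows.filter((row) => {
    // Assumption: search matches wallet name, address, or asset symbol.
    const haystack = [row.walletName, row.address, row.symbol].join(" ").toLowerCase();
    if (needle && !haystack.includes(needle)) return false;
    // Assumption: direction follows the sign of the fiat gap.
    if (direction === "Positive" && !(row.fiatGap > 0)) return false;
    if (direction === "Negative" && !(row.fiatGap < 0)) return false;
    return platform === "All" || row.platform === platform;
  });
}

// Platform select options: an assumed "All" entry, then each platform once, sorted.
function platformOptions(rows) {
  const unique = [...new Set(rows.map((row) => row.platform))].sort();
  return ["All", ...unique];
}

// Text for the count pill.
const countLabel = (visibleRows) => `${visibleRows.length} items`;

// True for the Escape key, or for a click on the overlay itself
// (clicks inside the modal have a different target).
function shouldCloseModal(event, overlay) {
  if (event.type === "keydown") return event.key === "Escape";
  return event.type === "click" && event.target === overlay;
}
```

Calling `applyFilters` and `countLabel` from the search box's `input` event and each select's `change` event keeps the pill current as the user types or picks an option.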

## No in-browser API calls

The HTML file makes **no HTTP requests**. It is a pure display interface.

Claude executes all mutations after the user copies a prompt from the dashboard and pastes it into the chat. Claude already has an authenticated MCP session, so the browser needs no credentials.
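
Since the page fetches no data, the gap rows have to be written into the file when it is generated. These notes do not say how; one possible approach, sketched here, is an inline JSON block. The `embedData` helper and the `gap-data` id are hypothetical, and the code is assumed to run in the generator rather than inside the page.

```javascript
// Hypothetical generator-side helper: serialize data into an inert JSON block.
function embedData(data) {
  // Escape "<" so a value containing a closing script tag cannot end the
  // block early. JSON.parse turns \u003c back into "<".
  const json = JSON.stringify(data).replace(/</g, "\\u003c");
  // Assumption: "gap-data" is the element id the page reads from.
  return `<script type="application/json" id="gap-data">${json}</script>`;
}
```

The page would then read the rows with `JSON.parse(document.getElementById("gap-data").textContent)`, which needs no network access.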
