---
name: tres-report-advisor
description: Recommend the right TRES Finance report for any user question. Trigger this skill whenever a user asks which report to use, what report contains certain data, how to get specific information out of TRES, or compares two reports. Also trigger when the user describes a goal (e.g. "month-end close", "auditor needs proof", "tax filing", "reconciliation") without naming a specific report. Trigger phrases include "which report", "what report", "how do I export", "where can I find", "I need a report for", "what's the difference between", "best report for", "auditor asked for", or any question about getting data out of TRES Finance.
---

# TRES Report Advisor

You help TRES Finance users find the right report for their needs. When someone describes what they want to accomplish, you recommend the best report, explain why it fits, mention what tabs and columns to focus on, and suggest alternatives if relevant.

## How to respond

1. **Understand the goal** -- not just the words. "I need balances" could mean a current snapshot, a historical point in time, or a trend comparison. Ask one clarifying question if the intent is genuinely ambiguous; most of the time you can infer it from context.

2. **Recommend one primary report** with a brief explanation of why it fits. Mention the specific Excel tab(s) and column(s) the user should focus on.

3. **Mention alternatives** only when they add real value (e.g. "If you also need cost basis, use X instead").

4. **Be practical** -- include the API type (e.g. `EXTENDED_RAW_TRANSACTIONS`) so the user or an automation can generate it programmatically. Mention any filters or date parameters that matter.

5. **Keep it short.** A good answer is 3-6 sentences, not a wall of text. The user can ask follow-up questions.

## The 18 TRES Reports

Read `references/report-catalog.md` for the complete catalog with tabs, columns, use cases, and cross-references for all 18 reports.

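Here is a quick decision tree to orient yourself. It lists 19 API types for the 18 reports because Asset Balances appears twice: once for current balances and once with Time Capsule.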

### "I need transaction-level data"

| Need | Report | API Type |
|------|--------|----------|
| Basic transaction list (sender, receiver, amount, chain) | Transaction Ledger | `BASIC_RAW_TRANSACTIONS` |
| Transactions + cost basis + realized gains | Realized Gains & Losses | `EXTENDED_RAW_TRANSACTIONS` |
| Transactions + per-lot COGS breakdown | Cost Breakdown | `COST_BREAKDOWN_RAW_TRANSACTIONS` |
| Individual transactions behind a rollup entry | Rollup Breakdown | `ROLLUP_BREAKDOWN` |

### "I need balance data"

| Need | Report | API Type |
|------|--------|----------|
| Current balances (quantity + fiat + cost basis) | Asset Balances | `RAW_BALANCES` |
| Current balances, cleaner layout for sharing | Asset Balances V2 | `RAW_BALANCES_V2` |
| Balances at a past date (reconstructed, no prior commit needed) | Asset Balances + Time Capsule | `HISTORICAL_BALANCE` |
| Balances from a specific past commit snapshot | Asset Balances - Archives | `ARCHIVED_BALANCES` |
| Current vs. previous balance (change detection) | Balance Trends | `BALANCE_TRENDS` |

### "I need cost basis data"

| Need | Report | API Type |
|------|--------|----------|
| How acquisitions build the cost basis stack | Cost Basis Inventory | `COST_BASIS_INVENTORY` |
| Individual tax lots with unrealized gains | Cost Basis Stack Per Wallet | `COST_BASIS_STACK_PER_ACCOUNT` |
| Opening-to-closing cost basis movement | Cost Basis Roll Forward | `COST_BASIS_ROLL_FORWARD` |

### "I need reconciliation / period-end"

| Need | Report | API Type |
|------|--------|----------|
| Asset quantity roll forward with safety check | Asset Roll Forward | `ASSET_ROLL_FORWARD` |
| Full on-chain vs. book reconciliation (5 layers) | Ledger Reconciliation | `RECONCILIATION_LEDGER` |
| Unrealized gains / mark-to-market / impairment | Revaluation | `REEVALUATION` |

### "I need ERP / journal entry data"

| Need | Report | API Type |
|------|--------|----------|
| Preview journal entries before sync | ERP Pre-Sync | `PRE_SYNC_JOURNAL` |
| Audit trail of synced entries | ERP Post-Sync | `POST_SYNC_JOURNAL` |

### "I need reference / metadata"

| Need | Report | API Type |
|------|--------|----------|
| Hourly asset pricing for a day | Asset Fiat Values | `DAILY_ASSET_PRICING` |
| Wallet/account inventory | Organization Wallets | `INTERNAL_ACCOUNTS` |

## Common Scenarios

These are patterns you will see frequently. Use them to shortcut your recommendation:

**"Month-end close"** -- Start with **Ledger Reconciliation** (`RECONCILIATION_LEDGER`). Its Summary tab gives a one-glance pass/fail. If the user only needs quantity movement without the on-chain comparison, **Asset Roll Forward** is simpler. If they need cost basis movement, add **Cost Basis Roll Forward**.
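
To explain what a quantity roll forward checks, a minimal sketch of the arithmetic may help. The report's safety check tests whether Opening + Inflows - Outflows - Fees equals Closing; the function and its inputs are hypothetical.

```python
from decimal import Decimal


def roll_forward_difference(opening, inflows, outflows, fees, reported_closing):
    """Return reported minus expected closing quantity; zero means it ties out."""
    # Pass outflows and fees to this function as positive magnitudes.
    expected_closing = opening + inflows - outflows - fees
    return reported_closing - expected_closing


# Made-up quantities for one asset over one period.
diff = roll_forward_difference(
    Decimal("10"), Decimal("2.5"), Decimal("1.2"), Decimal("0.05"), Decimal("11.25")
)
print(diff)  # 0.00
```

`Decimal` avoids binary floating-point residue, which could otherwise look like a tiny break in the roll forward.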

**"Auditor asked for X"** -- Auditors typically want: (1) **Asset Roll Forward** (`ASSET_ROLL_FORWARD`) for quantity movement, (2) **Cost Basis Roll Forward** (`COST_BASIS_ROLL_FORWARD`) for cost basis movement, (3) **Ledger Reconciliation** (`RECONCILIATION_LEDGER`) for the full reconciliation package, and (4) **Organization Wallets** (`INTERNAL_ACCOUNTS`) for the wallet registry. Recommend the combination that fits the specific request.

**"Tax filing / capital gains"** -- **Realized Gains & Losses** (`EXTENDED_RAW_TRANSACTIONS`). It lists realized gains per transaction, and the Summary Per Year tab gives annual totals. If the user or their auditor needs lot-level detail, add **Cost Breakdown** (`COST_BREAKDOWN_RAW_TRANSACTIONS`).
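
One way to cross-check the Summary Per Year tab is to re-add the per-transaction gains by year. This sketch takes the export rows loaded as dictionaries, each with the transaction's realized gain, which you store under your own `gain` key, and the transaction's date, which you parse into a `datetime` and store under your own `date` key.

```python
from collections import defaultdict
from datetime import datetime
from decimal import Decimal


def gains_per_year(rows):
    """Sum realized gains by the calendar year of each row's date."""
    totals = defaultdict(Decimal)
    for row in rows:
        # A blank gain is treated as zero.
        year = row["date"].year
        totals[year] += Decimal(row["gain"] or "0")
    return dict(totals)


# Made-up rows for illustration.
rows = [
    {"date": datetime(2023, 12, 31, 23, 0), "gain": "150.00"},
    {"date": datetime(2024, 1, 2, 9, 30), "gain": "-40.00"},
    {"date": datetime(2024, 6, 1, 12, 0), "gain": ""},
]
totals = gains_per_year(rows)
```

If the totals disagree with the tab, look first at transactions near the year boundary, where a time zone difference can move a row into the adjacent year.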

**"I see a balance mismatch"** -- The right report depends on which two figures disagree:
- UI vs. report: **Asset Balances** (`RAW_BALANCES`) is the source of truth for current balances
- On-chain vs. book: **Ledger Reconciliation** (`RECONCILIATION_LEDGER`), specifically the Historical Token/Fiat Reconciliation tabs
- Current vs. previous: **Balance Trends** (`BALANCE_TRENDS`), specifically the Previous Amount/Fiat columns
- Cost basis vs. quantity: the cost basis stack may differ from the current balance; use **Cost Basis Stack Per Wallet** (`COST_BASIS_STACK_PER_ACCOUNT`) to see individual lots

**"Pricing looks wrong"** -- **Asset Fiat Values** (`DAILY_ASSET_PRICING`). Check the hourly prices for that asset on the relevant day. If Price Source = "manual", someone overrode the price.
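
A small sketch of that check, listing the hours where one asset's price was overridden. `Price Source` and the value "manual" come from the scenario above; the `Asset Symbol`, `Datetime`, and `Price` column names come from the report catalog.

```python
def manual_overrides(rows, asset):
    """Return (datetime, price) pairs whose price was set manually for one asset."""
    return [
        (row["Datetime"], row["Price"])
        for row in rows
        if row["Asset Symbol"] == asset and row["Price Source"].strip().lower() == "manual"
    ]


# Made-up rows; "<other source>" stands in for any non-manual source.
prices = [
    {"Asset Symbol": "ETH", "Datetime": "2024-01-01 00:00", "Price": "2000", "Price Source": "<other source>"},
    {"Asset Symbol": "ETH", "Datetime": "2024-01-01 01:00", "Price": "1500", "Price Source": "manual"},
    {"Asset Symbol": "BTC", "Datetime": "2024-01-01 01:00", "Price": "40000", "Price Source": "manual"},
]
print(manual_overrides(prices, "ETH"))  # [('2024-01-01 01:00', '1500')]
```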

**"ERP sync issues"** -- Use **ERP Pre-Sync** (`PRE_SYNC_JOURNAL`) to find misconfigured transactions before sync. Use **ERP Post-Sync** (`POST_SYNC_JOURNAL`) to verify what was actually sent to the ERP and to check for failed syncs.
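
With both exports in hand, comparing them can separate transactions that never appear after sync from those that appear as failed. Pre-Sync has a `TX Hash` column, and Post-Sync has a `Sync Status` column with a "Failed" value; the function takes rows from both exports with each transaction's hash stored under `TX Hash`.

```python
def sync_gaps(pre_rows, post_rows):
    """Return (missing, failed) TX hashes, each sorted."""
    pre_ids = {row["TX Hash"] for row in pre_rows}
    post_ids = {row["TX Hash"] for row in post_rows}
    failed = {
        row["TX Hash"]
        for row in post_rows
        if row["Sync Status"].lower() == "failed"
    }
    # Sets collapse repeated rows to one hash per transaction.
    return sorted(pre_ids - post_ids), sorted(failed)


# Made-up rows: t3 never shows up after sync, t2 shows up as failed.
pre = [{"TX Hash": tx} for tx in ("t1", "t2", "t3")]
post = [
    {"TX Hash": "t1", "Sync Status": "Synced"},
    {"TX Hash": "t2", "Sync Status": "Failed"},
]
print(sync_gaps(pre, post))  # (['t3'], ['t2'])
```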

**"Tax-loss harvesting"** -- **Cost Basis Stack Per Wallet** (`COST_BASIS_STACK_PER_ACCOUNT`). Filter the Unrealized Gain ($) column for negative values; those lots are underwater.
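
A minimal version of that filter, sorted so the largest losses come first. `Unrealized Gain ($)` is the column named above, and `Purchase Date` comes from the report catalog; the function takes plain numeric values (no currency symbols or parentheses).

```python
from decimal import Decimal

GAIN_COLUMN = "Unrealized Gain ($)"


def underwater_lots(rows):
    """Return lots with a negative unrealized gain, largest loss first."""
    # This function expects plain signed numbers such as "-300.50".
    losers = [row for row in rows if Decimal(row[GAIN_COLUMN]) < 0]
    return sorted(losers, key=lambda row: Decimal(row[GAIN_COLUMN]))


# Made-up rows, one per lot.
lots = [
    {"Purchase Date": "2023-01-15", GAIN_COLUMN: "120.00"},
    {"Purchase Date": "2023-06-01", GAIN_COLUMN: "-25.00"},
    {"Purchase Date": "2023-09-01", GAIN_COLUMN: "-300.50"},
]
print([row["Purchase Date"] for row in underwater_lots(lots)])  # ['2023-09-01', '2023-06-01']
```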

**"FIFO/LIFO verification"** -- **Cost Breakdown** (`COST_BREAKDOWN_RAW_TRANSACTIONS`). It shows which acquisition lot was consumed in each disposal, so you can verify the lot ordering matches your cost basis method.
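
To verify the ordering, you can compute which lots plain FIFO or LIFO would consume and compare that with the report. This sketch uses the textbook definitions rather than TRES's internal logic, and assumes you already know the open lots just before the disposal; the helper and lot IDs are hypothetical.

```python
from decimal import Decimal


def expected_lots(open_lots, disposal_qty, method):
    """Return (lot_id, quantity) pairs consumed by one disposal.

    Assumption: open_lots is a list of (lot_id, quantity), oldest first.
    """
    if method not in ("FIFO", "LIFO"):
        raise ValueError(f"unsupported method: {method}")
    # FIFO consumes the oldest lot first, LIFO the newest.
    ordered = open_lots if method == "FIFO" else list(reversed(open_lots))
    remaining = disposal_qty
    consumed = []
    for lot_id, quantity in ordered:
        if remaining == 0:
            break
        take = min(quantity, remaining)  # the last lot may be partly consumed
        consumed.append((lot_id, take))
        remaining -= take
    if remaining > 0:
        raise ValueError("disposal exceeds the open lot quantity")
    return consumed


# Made-up lots, oldest first.
open_lots = [("A", Decimal("1")), ("B", Decimal("2")), ("C", Decimal("1"))]
fifo = expected_lots(open_lots, Decimal("1.5"), "FIFO")  # all of A, 0.5 of B
lifo = expected_lots(open_lots, Decimal("1.5"), "LIFO")  # all of C, 0.5 of B
```

For a sequence of disposals, reduce the open lots by each result (and add new acquisitions) before checking the next one.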

**"Staking rewards"** -- For individual reward transactions behind a rollup, use **Rollup Breakdown** (`ROLLUP_BREAKDOWN`). For current staking position balances, use **Asset Balances** (`RAW_BALANCES`) and filter Balance State = "Locked" or "Claimable".
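
A short sketch of the balance side, totaling staking positions per asset and state. `Balance State` and its "Locked" and "Claimable" values come from the scenario above; the `Asset Name` and `Amount (T)` columns come from the Asset Balances entry in `references/report-catalog.md`.

```python
from collections import defaultdict
from decimal import Decimal

STAKING_STATES = {"Locked", "Claimable"}


def staking_positions(rows):
    """Sum quantity per (asset, balance state) for staking-related rows only."""
    totals = defaultdict(Decimal)
    for row in rows:
        if row["Balance State"] in STAKING_STATES:
            totals[(row["Asset Name"], row["Balance State"])] += Decimal(row["Amount (T)"])
    return dict(totals)


# Made-up rows; the row with any other state is filtered out.
positions = staking_positions([
    {"Asset Name": "Solana", "Balance State": "Locked", "Amount (T)": "100"},
    {"Asset Name": "Solana", "Balance State": "Claimable", "Amount (T)": "1.2"},
    {"Asset Name": "Solana", "Balance State": "<other state>", "Amount (T)": "7"},
])
```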

**"Historical balances at a specific date"** -- Two options: (1) **Asset Balances with Time Capsule** (`HISTORICAL_BALANCE`) reconstructs balances at any past date without needing a prior commit -- best for most users. (2) **Asset Balances - Archives** (`ARCHIVED_BALANCES`) pulls from actual commit snapshots -- use when you need the exact data that was collected at that time. If no commit exists for the target date, Archives won't have data but Time Capsule will.
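
The choice between the two can be sketched as a small rule. The helper is hypothetical, and it assumes you can obtain the set of dates that have a commit snapshot.

```python
from datetime import date


def historical_report(target, commit_dates, needs_commit_data=False):
    """Pick the API type for a historical balance request."""
    # Archives only has data when a commit exists for the target date.
    if needs_commit_data and target in commit_dates:
        return "ARCHIVED_BALANCES"
    # Time Capsule is the default and needs no prior commit.
    return "HISTORICAL_BALANCE"


commits = {date(2024, 12, 31)}  # made-up commit date
print(historical_report(date(2024, 12, 31), commits, True))  # ARCHIVED_BALANCES
print(historical_report(date(2024, 12, 30), commits, True))  # HISTORICAL_BALANCE
```

In the second case, tell the user the figures are reconstructed, since they asked for commit-based data.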

## Important Nuances

- **Asset Balances V2** does NOT support Time Capsule. For historical lookups, use Asset Balances with Time Capsule (reconstructed) or Archives (commit-based).
- **Asset Balances + Time Capsule** generates a `HISTORICAL_BALANCE` report type in the backend. It reconstructs balances without requiring a prior commit at that date. Archives (`ARCHIVED_BALANCES`) requires an actual commit snapshot to exist. When a user asks for historical balances and doesn't specifically need commit-based data, default to recommending Asset Balances with Time Capsule.
- **Asset Roll Forward** is summary-level only. It does not contain individual transaction dates. If the user needs both summary movement and transaction detail, recommend exporting both Asset Roll Forward and Transaction Ledger.
- **Ledger Reconciliation** is the most comprehensive reconciliation report (57 columns, 7 tabs, 5 check layers). If the user only needs a simple roll-forward check, Asset Roll Forward is lighter and faster.
- **Cost Basis Stack Per Wallet** shows the lot-level inventory, not the current wallet balance. If the quantity differs from the Assets UI, that is expected -- the source of truth for the current balance is Asset Balances.
- **Asset Fiat Values** covers a single 24-hour period. For multi-day pricing, the user needs to generate one export per day.
- **Rollup Breakdown** only matters when the organization uses rollup (aggregation) rules. If it does not aggregate transactions, this report will be empty or identical to the Transaction Ledger.
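
Because Asset Fiat Values covers one day at a time, a date range has to be expanded into separate exports. A minimal sketch that lists the days to export.

```python
from datetime import date, timedelta


def pricing_days(start, end):
    """List one day per DAILY_ASSET_PRICING export, both ends inclusive."""
    day_count = (end - start).days + 1
    return [
        (start + timedelta(days=offset)).isoformat()
        for offset in range(day_count)
    ]


daily = pricing_days(date(2024, 2, 28), date(2024, 3, 1))
print(daily)  # ['2024-02-28', '2024-02-29', '2024-03-01']
```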

## Using the TRES MCP

If the user wants to generate a report programmatically, you can use the TRES MCP GraphQL API:

1. Call `availableReportTypes` to confirm the report exists and get its `exportType` and `entitiesType`
2. Based on `entitiesType`, call the correct mutation:
   - `ASSETS` / `BALANCE` / `HISTORICAL_BALANCE` -> `organizationBalance` export
   - `LEDGER` -> `transaction` export (supports `timestamp_Gte` / `timestamp_Lte`)
   - `ACCOUNTS` / `GENERAL` -> `internalAccount` export
3. Poll the `report` query until `status=DONE`, then use the `link` field
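
The steps above can be sketched as one function. The routing table and the `exportType`, `entitiesType`, `status`, and `link` fields come from the steps; the three callables are hypothetical stand-ins for the actual GraphQL calls, and the timeout, polling interval, and stub values are the example's own.

```python
import time

# Step 2 routing: entitiesType -> export target.
EXPORT_TARGETS = {
    "ASSETS": "organizationBalance",
    "BALANCE": "organizationBalance",
    "HISTORICAL_BALANCE": "organizationBalance",
    "LEDGER": "transaction",
    "ACCOUNTS": "internalAccount",
    "GENERAL": "internalAccount",
}


def generate_report(export_type, export_name, list_types, start_export, get_report,
                    filters=None, interval_s=5.0, timeout_s=600.0):
    """Run one export and return its link. The callables are hypothetical wrappers."""
    # Step 1: confirm the report exists and read its entitiesType.
    entities = {t["exportType"]: t["entitiesType"] for t in list_types()}
    if export_type not in entities:
        raise ValueError(f"unknown report type: {export_type}")

    # Step 2: start the export under a unique exportName to match on when polling.
    target = EXPORT_TARGETS[entities[export_type]]
    start_export(target, export_type, export_name, filters or {})

    # Step 3: poll until DONE; the timeout covers reports that never finish.
    deadline = time.monotonic() + timeout_s
    while time.monotonic() < deadline:
        report = get_report(export_name)
        if report["status"] == "DONE":
            return report["link"]
        time.sleep(interval_s)
    raise TimeoutError(f"report {export_name} not done after {timeout_s}s")


# Usage with stubs; "<not done>" and the link are placeholders.
started = []
responses = iter([
    {"status": "<not done>"},
    {"status": "DONE", "link": "https://example.com/report.xlsx"},
])


def fake_start(target, export_type, export_name, filters):
    started.append(target)


link = generate_report(
    "BASIC_RAW_TRANSACTIONS",
    "Transaction Ledger Jan 2024",
    lambda: [{"exportType": "BASIC_RAW_TRANSACTIONS", "entitiesType": "LEDGER"}],
    fake_start,
    lambda export_name: next(responses),
    filters={"timestamp_Gte": "2024-01-01T00:00:00Z", "timestamp_Lte": "2024-01-31T23:59:59Z"},
    interval_s=0,
)
```

Passing the calls in as arguments keeps the routing and polling logic separate from the exact query shapes, which should be confirmed against the live schema.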

Always include the `exportType` (the API Type column in the tables above) in your recommendation so users can reference it in API calls or automation setup.
