# TRES Finance Report Catalog

Complete reference for all 18 TRES Finance reports, plus the Historical Balance Format (6a) generated from Asset Balances. Each entry lists the API type, Excel tabs, key columns, primary use cases, and cross-references to related reports.

---

## 1. Transaction Ledger
- **API Type**: `BASIC_RAW_TRANSACTIONS`
- **Category**: Transaction Reports
- **Tabs (1)**: raw_data
- **Key Columns**: Timestamp, Sender Address, Receiver Address, Token Amount, Fiat Value, Classification, Chain, TX Hash, Wallet Name, Sub Type, Is Internal
- **Use Cases**: Daily transaction monitoring, sharing tx data with external parties, feeding downstream systems, filtered ledger exports
- **Related**: Realized Gains & Losses (adds cost basis), Cost Breakdown (adds lot detail), Rollup Breakdown (expands aggregated txs)
- **Notes**: Lightest and fastest transaction export. Respects UI filters applied before export.

## 2. Realized Gains & Losses
- **API Type**: `EXTENDED_RAW_TRANSACTIONS`
- **Category**: Transaction Reports
- **Tabs (4)**: Summary Per Asset, Summary Per Year, Summary per Tx Activity, raw_data
- **Key Columns**: Everything in Transaction Ledger + Cost Basis ($), Realized Gain ($), COGS ($), Running Balance (T), Running Balance ($), Inventory Method, ERP Account columns
- **Use Cases**: Tax filing (use the Summary Per Year tab), capital gains reconciliation (sum per asset per year), cost basis audit (verify COGS against the Inventory Method), ERP pre-check (review account columns), lot-level analysis
- **Related**: Transaction Ledger (baseline), Cost Breakdown (per-lot COGS), Rollup Breakdown
- **Notes**: The go-to report for tax and capital gains. The Summary Per Year tab gives annual totals at a glance.

## 3. Cost Breakdown Raw Transactions
- **API Type**: `COST_BREAKDOWN_RAW_TRANSACTIONS`
- **Category**: Transaction Reports
- **Tabs (1)**: raw_data
- **Key Columns**: Everything in Realized Gains & Losses + COGS Lot Date, COGS Lot Price, COGS Lot Quantity, COGS Lot Wallet, COGS Lot TX Hash
- **Use Cases**: FIFO/LIFO verification (check lot purchase order), tax-lot tracing (see which acquisitions each disposal consumed), cross-wallet lot tracking, auditor requests for the full acquisition-to-disposal chain
- **Related**: Realized Gains & Losses (same data minus lot detail), Cost Basis Stack Per Wallet (lot inventory)
- **Notes**: Deepest transaction export. Essential when auditors ask "which specific lot was sold".

## 4. Rollup Breakdown
- **API Type**: `ROLLUP_BREAKDOWN`
- **Category**: Transaction Reports
- **Tabs (1)**: raw_data (46 columns, same structure as Transaction Ledger)
- **Key Columns**: Same as Transaction Ledger, plus Rollup Parent TX Hash
- **Use Cases**: Rollup verification (compare the sum of individual txs against the rollup entry), granular staking analysis (individual reward events), audit detail (individual tx hashes)
- **Related**: Transaction Ledger
- **Notes**: Only relevant for orgs using rollup/aggregation rules. Empty if no rollups are configured.
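
Rollup verification can be sketched as a group-by on Rollup Parent TX Hash compared against each rollup's total. The function name, tolerance, and sample rows are hypothetical.

```python
from collections import defaultdict
from decimal import Decimal


def rollup_mismatches(breakdown_rows, rollup_totals, tolerance=Decimal("0.00000001")):
    """Hypothetical helper: map parent hash to (sum of children - rollup amount)."""
    child_sums = defaultdict(Decimal)
    for row in breakdown_rows:
        child_sums[row["Rollup Parent TX Hash"]] += Decimal(row["Token Amount"])

    # Rollup totals supplied by the caller, keyed by the parent hash.
    parents = {parent: Decimal(amount) for parent, amount in rollup_totals.items()}

    mismatches = {}
    for parent, total in child_sums.items():
        # A parent absent from the totals is treated as amount zero.
        diff = total - parents.get(parent, Decimal(0))
        if abs(diff) > tolerance:
            mismatches[parent] = diff
    return mismatches


# Made-up rows for illustration only.
breakdown = [
    {"Rollup Parent TX Hash": "r1", "Token Amount": "0.5"},
    {"Rollup Parent TX Hash": "r1", "Token Amount": "0.25"},
    {"Rollup Parent TX Hash": "r2", "Token Amount": "1.0"},
]
totals = {"r1": "0.75", "r2": "1.5"}
print(rollup_mismatches(breakdown, totals))
```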

## 5. Asset Balances
- **API Type**: `RAW_BALANCES`
- **Category**: Balance Reports
- **Tabs (6)**: By Asset, By Wallet, By Platform, By Position, Cost Basis, raw_data
- **Key Columns**: Asset Name/Symbol, Wallet Name/Address, Platform, Amount (T), Fiat Value ($), Unit Price ($), Cost Basis ($), Unrealized Gain ($), Balance State, Reconciliation Status, Is Verified
- **Use Cases**: Portfolio overview, wallet audit, cost basis review, staking position check (filter by Balance State), unverified token cleanup, historical balance lookup (with Time Capsule)
- **Related**: Asset Balances V2 (cleaner layout), Archives (commit-based historical), Balance Trends (change detection)
- **Notes**: Source of truth for current balances. Matches the Assets UI. Five pivot tabs slice the same data by different dimensions. **Supports Time Capsule**: when enabled, the export generates a Historical Balance Format report (`HISTORICAL_BALANCE`) that reconstructs balances at a past date without needing a prior commit.

## 6. Asset Balances V2
- **API Type**: `RAW_BALANCES_V2`
- **Category**: Balance Reports
- **Tabs (3)**: Asset Balances - PT, Cost Basis, raw_data
- **Key Columns**: Same underlying data as Asset Balances
- **Use Cases**: Board/executive reporting (clean summary), cost basis summary by asset class, sharing with external parties (cleaner layout)
- **Related**: Asset Balances (more pivot tabs), Archives (commit-based historical)
- **Notes**: Does NOT support Time Capsule. Use Asset Balances (with Time Capsule) or Archives for historical lookups.

## 6a. Historical Balance Format
- **API Type**: `HISTORICAL_BALANCE`
- **Category**: Balance Reports
- **Not a standalone UI report**: generated when Asset Balances is exported with Time Capsule enabled
- **Key Columns**: Same as Asset Balances but showing reconstructed balances at the selected past date
- **Use Cases**: Month-end close without a prior commit, auditor balance confirmation, ad-hoc historical lookups
- **Related**: Asset Balances (current), Archives (commit-based historical)
- **Notes**: Reconstructs balances at any past date. Does not depend on a commit existing at that date, unlike Archives. This is the default recommendation for most "historical balance" questions.

## 7. Asset Balances - Archives
- **API Type**: `ARCHIVED_BALANCES`
- **Category**: Balance Reports
- **Tabs (4)**: Fiat Value Summary, Amount Summary By Application, Amount Summary, raw_data (36 columns)
- **Key Columns**: Commit Time, Asset Name/Symbol, Wallet Name/Address, Platform, Historical Balance (T), Historical Balance ($), Running Balance (T), Running Balance ($), Balance State, Unit Price
- **Use Cases**: Historical balance verification from actual commit data, balance trend analysis across all commit dates, audit evidence when commit-based snapshots are required
- **Related**: Asset Balances (current), Historical Balance Format (reconstructed historical), Balance Trends (current vs. previous)
- **Notes**: Uses actual commit snapshots for historical data. Unlike Asset Balances + Time Capsule (which reconstructs balances), Archives requires a commit to have been completed at or near the target date. Best when you need the exact data that was collected, not a reconstruction.
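
The choice among the four balance reports above can be sketched as a small decision function. The API types come from this catalog; the function name and its boolean parameters are hypothetical.

```python
def pick_balance_report(historical, needs_collected_data=False,
                        commit_near_date=False, clean_layout=False):
    """Hypothetical helper: return the API type of a suitable balance report."""
    if historical:
        # Archives requires a commit completed at or near the target date.
        if needs_collected_data and commit_near_date:
            return "ARCHIVED_BALANCES"
        # Default: Asset Balances with Time Capsule, which is a reconstruction.
        return "HISTORICAL_BALANCE"
    # V2 has the cleaner layout but no Time Capsule support.
    return "RAW_BALANCES_V2" if clean_layout else "RAW_BALANCES"


print(pick_balance_report(historical=True))  # HISTORICAL_BALANCE
```

If collected data is required but no commit exists near the date, this sketch falls back to the reconstruction, and the user should be told that it is one.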

## 8. Balance Trends
- **API Type**: `BALANCE_TRENDS`
- **Category**: Balance Reports
- **Tabs (6)**: By Asset, By Wallet, By Platform, By Position, Cost Basis, raw_data (40 columns)
- **Key Columns**: Everything in Asset Balances + Previous Amount (T), Previous Fiat Value ($), Amount Change (T), Fiat Value Change ($)
- **Use Cases**: Anomaly detection (spot unexpected changes), daily monitoring, price impact analysis (isolate price vs. quantity movement), board reporting with built-in comparison
- **Related**: Asset Balances (current only), Archives (historical)
- **Notes**: Compares current snapshot to the previous data collection cycle. Same pivot tabs as Asset Balances plus four trend columns.
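
One way to isolate price from quantity movement is to value the amount change at the previous unit price and attribute the remainder to price. This split is an assumed convention, not something the report computes; the function name and sample row are hypothetical.

```python
from decimal import Decimal


def split_value_change(row):
    """Hypothetical helper: return (quantity_effect, price_effect) in dollars."""
    prev_qty = Decimal(row["Previous Amount (T)"])
    qty = Decimal(row["Amount (T)"])
    prev_value = Decimal(row["Previous Fiat Value ($)"])
    total_change = Decimal(row["Fiat Value ($)"]) - prev_value

    if prev_qty == 0:
        # New position: no previous price, so attribute everything to quantity.
        return total_change, Decimal(0)

    # Assumed convention: quantity change is valued at the previous unit price.
    prev_price = prev_value / prev_qty
    quantity_effect = (qty - prev_qty) * prev_price
    # The remainder equals qty * (current price - previous price).
    return quantity_effect, total_change - quantity_effect


# Made-up row: 10 units at $2,000 become 12 units at $2,500.
row = {
    "Previous Amount (T)": "10",
    "Amount (T)": "12",
    "Previous Fiat Value ($)": "20000",
    "Fiat Value ($)": "30000",
}
quantity_effect, price_effect = split_value_change(row)
print(quantity_effect, price_effect)  # 4000 6000
```

The two effects always add up to the total change in fiat value.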

## 9. Cost Basis Inventory
- **API Type**: `COST_BASIS_INVENTORY`
- **Category**: Cost Basis Reports
- **Tabs (1)**: raw_data (11 columns)
- **Key Columns**: Asset Name, Wallet, TX Hash, Sub TX Index, Acquisition Date, Quantity, Unit Cost, Total Cost, Is Taxable, Is Internal Transfer
- **Use Cases**: Inventory verification (confirm all acquisitions are tracked), internal transfer audit (verify transfers are paired correctly), non-taxable inflow tracking
- **Related**: Cost Basis Stack Per Wallet (lot-level view), Cost Basis Roll Forward (period movement)
- **Notes**: Sub-transaction level view of how each acquisition builds the cost basis stack.
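
A minimal row-level check for inventory verification, assuming Total Cost equals Quantity times Unit Cost. The function name, the one-cent tolerance, and the sample rows are hypothetical.

```python
from decimal import Decimal


def cost_mismatches(rows, tolerance=Decimal("0.01")):
    """Hypothetical helper: list (TX Hash, Sub TX Index) whose cost does not tie out."""
    flagged = []
    for row in rows:
        # Assumption: Total Cost = Quantity * Unit Cost.
        expected = Decimal(row["Quantity"]) * Decimal(row["Unit Cost"])
        if abs(expected - Decimal(row["Total Cost"])) > tolerance:
            flagged.append((row["TX Hash"], row["Sub TX Index"]))
    return flagged


# Made-up rows for illustration only.
rows = [
    {"TX Hash": "0xa", "Sub TX Index": 0, "Quantity": "2", "Unit Cost": "1500", "Total Cost": "3000"},
    {"TX Hash": "0xb", "Sub TX Index": 1, "Quantity": "1", "Unit Cost": "1500", "Total Cost": "1520"},
]
print(cost_mismatches(rows))  # [('0xb', 1)]
```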

## 10. Cost Basis Stack Per Wallet
- **API Type**: `COST_BASIS_STACK_PER_ACCOUNT`
- **Category**: Cost Basis Reports
- **Tabs (1)**: raw_data (22 columns)
- **Key Columns**: Asset Name/Symbol, Wallet Name, Purchase Date, Purchase Price ($), Remaining Quantity (T), Original Quantity (T), Unrealized Gain ($), Impairment ($), Fair Value ($), Cost Basis Method
- **Use Cases**: Tax-loss harvesting (find lots with negative unrealized gains), FIFO/LIFO verification, impairment testing (ASC 350), fair value reporting (ASU 2023-08), IFRS reporting (IAS 38), lot-level audit
- **Related**: Cost Basis Inventory (acquisition detail), Cost Basis Roll Forward (period movement), Revaluation (mark-to-market)
- **Notes**: Shows individual tax lots, not the current wallet balance, so quantities may differ from the Assets UI. This is expected.
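
A minimal sketch of the tax-loss harvesting filter, assuming losses appear as negative values in Unrealized Gain ($). The function name and sample lots are hypothetical.

```python
from decimal import Decimal


def harvest_candidates(lots):
    """Hypothetical helper: open lots held at a loss, largest loss first."""
    candidates = [
        lot for lot in lots
        # Skip fully consumed lots; assume losses are negative numbers.
        if Decimal(lot["Remaining Quantity (T)"]) > 0
        and Decimal(lot["Unrealized Gain ($)"]) < 0
    ]
    # Ascending order puts the most negative value first.
    return sorted(candidates, key=lambda lot: Decimal(lot["Unrealized Gain ($)"]))


# Made-up lots for illustration only.
lots = [
    {"Purchase Date": "2023-01-10", "Remaining Quantity (T)": "1", "Unrealized Gain ($)": "400"},
    {"Purchase Date": "2023-06-01", "Remaining Quantity (T)": "2", "Unrealized Gain ($)": "-75"},
    {"Purchase Date": "2023-09-15", "Remaining Quantity (T)": "1", "Unrealized Gain ($)": "-300"},
]
print([lot["Purchase Date"] for lot in harvest_candidates(lots)])
# ['2023-09-15', '2023-06-01']
```

Whether a listed lot is the one actually disposed of still depends on the Cost Basis Method.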

## 11. Cost Basis Roll Forward
- **API Type**: `COST_BASIS_ROLL_FORWARD`
- **Category**: Cost Basis Reports
- **Tabs (3)**: Summary, Inventory Reconciliation, raw_data (29 columns)
- **Key Columns**: Asset Name, Wallet Name, Open/Close Cost Basis ($), Open/Close Inventory (T), Acquisitions (T/$), Disposals (T/$), Fees (T/$), Realized Gains ($), Unrealized Gains ($), Check columns
- **Use Cases**: Period-end cost basis close, realized gains reconciliation to P&L, auditor deliverable (summary + breakdown), unrealized gains tracking
- **Related**: Asset Roll Forward (quantity-only version), Cost Basis Stack Per Wallet (lot detail), Realized Gains & Losses (transaction-level)
- **Notes**: Bridges opening to closing cost basis. The auditor-ready cost basis reconciliation report.

## 12. Asset Roll Forward
- **API Type**: `ASSET_ROLL_FORWARD`
- **Category**: Reconciliation Reports
- **Tabs (2)**: Overview, raw_data (19 columns)
- **Key Columns**: Asset Name/Symbol, Wallet Name/Address, Platform, Open Balance (T), Inflows (T), Outflows (T), Fees (T), Close Balance (T), Safety Check (boolean), Internal Transfers (T)
- **Use Cases**: Auditor deliverable (asset movement), month-end reconciliation, discrepancy investigation (filter Safety Check = False), treasury reporting
- **Related**: Cost Basis Roll Forward (adds cost basis), Ledger Reconciliation (full on-chain comparison)
- **Notes**: Summary-level only. Does NOT contain individual transaction dates. If the user needs tx detail, also export Transaction Ledger.
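
A sketch of the quantity identity that Safety Check tests: False means Opening + Inflows - Outflows - Fees != Closing. The function name, tolerance, and sample row are hypothetical.

```python
from decimal import Decimal


def roll_forward_ties_out(row, tolerance=Decimal("0.00000001")):
    """Hypothetical helper: does open balance plus movements equal close balance?"""
    expected = (
        Decimal(row["Open Balance (T)"])
        + Decimal(row["Inflows (T)"])
        - Decimal(row["Outflows (T)"])
        - Decimal(row["Fees (T)"])
    )
    return abs(Decimal(row["Close Balance (T)"]) - expected) <= tolerance


# Made-up row: 100 + 25 - 10 - 0.5 = 114.5.
row = {
    "Open Balance (T)": "100",
    "Inflows (T)": "25",
    "Outflows (T)": "10",
    "Fees (T)": "0.5",
    "Close Balance (T)": "114.5",
}
print(roll_forward_ties_out(row))  # True
```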

## 13. Revaluation
- **API Type**: `REEVALUATION`
- **Category**: Reconciliation Reports
- **Tabs (1)**: raw_data
- **Key Columns**: Asset Name/Symbol, Wallet Name, Cost Basis ($), Fair Market Value ($), Unrealized Gain/Loss ($), Impairment ($), Impairment Recovery ($), Accounting Standard
- **Use Cases**: Period-end mark-to-market, impairment testing (ASC 350), fair value reporting (ASU 2023-08), IFRS revaluation model (IAS 38)
- **Related**: Cost Basis Stack Per Wallet (lot-level detail), Asset Balances (current fair values)
- **Notes**: Supports US GAAP and IFRS standards. Generate at period-end for mark-to-market journal entries.
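
A simplified sketch of how the two US GAAP treatments differ at period-end: ASC 350 impairment only writes the carrying value down, while ASU 2023-08 remeasures to fair value in both directions. It assumes a single period-end fair value and omits IAS 38. The function name, standard labels, and sample amounts are hypothetical.

```python
from decimal import Decimal


def period_end_adjustment(carrying_value, fair_value, standard):
    """Hypothetical helper: signed adjustment to the carrying value."""
    change = fair_value - carrying_value
    if standard == "ASC 350":  # assumed label
        # Impairment model: record declines, ignore increases.
        return min(change, Decimal(0))
    if standard == "ASU 2023-08":  # assumed label
        # Fair value model: record both gains and losses.
        return change
    raise ValueError(f"standard not covered by this sketch: {standard}")


# Made-up amounts for illustration only.
print(period_end_adjustment(Decimal(1000), Decimal(1300), "ASC 350"))      # 0
print(period_end_adjustment(Decimal(1000), Decimal(1300), "ASU 2023-08"))  # 300
```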

## 14. Ledger Reconciliation
- **API Type**: `RECONCILIATION_LEDGER`
- **Category**: Reconciliation Reports
- **Tabs (7, plus raw_data)**: Summary, Inventory Reconciliation, Running Token Reconciliation, Running Fiat Reconciliation, Historical Token Reconciliation, Historical Fiat Reconciliation, Roll Forward Reconciliation
- **Key Columns (57 in raw_data)**: Balance ID, Wallet Name/Address, Asset Name/Symbol, Platform, Open/Close Running Balance (T/$), Open/Close Historical Balance (T/$), Open/Close Reversed Balance (T/$), Inflow/Outflow/Fees (T/$), Realized Gains ($), Unrealized Gains ($), Slippage (T/$), Check columns, Has Price?, Unit Prices
- **Use Cases**: Month-end close sign-off (Summary tab pass/fail), on-chain vs. book discrepancy (Historical tabs), roll-forward validation, auditor deliverable (full package), slippage investigation
- **Related**: Asset Roll Forward (simpler quantity check), Cost Basis Roll Forward (cost basis version), Asset Balances - Archives (point-in-time snapshots)
- **Notes**: The most comprehensive reconciliation report, with five check layers. Start from the Summary tab and drill down only if checks fail. If the user only needs a simple roll-forward, Asset Roll Forward is lighter.
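
A minimal sketch of the on-chain vs. book drill-down, using Check Close (T) from the Historical Token Reconciliation tab, where a non-zero value means the on-chain balance differs from the book balance. The function name, tolerance, and sample rows are hypothetical.

```python
from decimal import Decimal


def book_vs_chain(rows, tolerance=Decimal("0.00000001")):
    """Hypothetical helper: list (Balance ID, Check Close (T)), largest gap first."""
    gaps = []
    for row in rows:
        # Non-zero means the on-chain balance differs from the book balance.
        check = Decimal(row["Check Close (T)"])
        if abs(check) > tolerance:
            gaps.append((row["Balance ID"], check))
    return sorted(gaps, key=lambda gap: abs(gap[1]), reverse=True)


# Made-up rows for illustration only.
rows = [
    {"Balance ID": "b1", "Check Close (T)": "0"},
    {"Balance ID": "b2", "Check Close (T)": "0.5"},
    {"Balance ID": "b3", "Check Close (T)": "-2"},
]
print([balance_id for balance_id, _ in book_vs_chain(rows)])  # ['b3', 'b2']
```

Token gaps are only comparable within one asset; across assets, ranking by the ($) columns is more meaningful.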

## 15. ERP Pre-Sync
- **API Type**: `PRE_SYNC_JOURNAL`
- **Category**: ERP Reports
- **Tabs (2)**: Chart of Accounts Summary, raw_data (58 columns)
- **Key Columns**: TX Hash, Date, Classification, Debit Account, Credit Account, Debit Amount, Credit Amount, Configuration Status, Missing Account Flag, Fiat Value, ERP Document Type
- **Use Cases**: Pre-sync review (find misconfigured txs), missing account mapping (locate txs without Chart of Accounts rules), debit/credit verification, rule testing before sync
- **Related**: ERP Post-Sync (what was actually sent), Realized Gains & Losses (transaction detail)
- **Notes**: Always review this before syncing to catch missing accounts and wrong mappings.
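
The debit/credit check can be sketched in one pass, grouping rows by TX Hash. The function name and sample rows are hypothetical.

```python
from collections import defaultdict
from decimal import Decimal


def pre_sync_issues(rows):
    """Hypothetical helper: return unbalanced txs."""
    net = defaultdict(Decimal)
    for row in rows:
        tx = row["TX Hash"]
        # Blank amount cells count as zero.
        net[tx] += Decimal(row["Debit Amount"] or "0") - Decimal(row["Credit Amount"] or "0")
    # Double-entry rule: debits and credits must net to zero per transaction.
    unbalanced = {tx: diff for tx, diff in net.items() if diff != 0}
    return unbalanced


# Made-up rows for illustration only.
rows = [
    {"TX Hash": "0xa", "Debit Amount": "100", "Credit Amount": "100"},
    {"TX Hash": "0xb", "Debit Amount": "50", "Credit Amount": ""},
]
unbalanced = pre_sync_issues(rows)
print(sorted(unbalanced))  # ['0xb']
```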

## 16. ERP Post-Sync
- **API Type**: `POST_SYNC_JOURNAL`
- **Category**: ERP Reports
- **Tabs (1)**: raw_data (8 columns)
- **Key Columns**: TX Hash, Date, Debit/Credit Account, Amount, Sync Status, ERP Document Number, Error Message
- **Use Cases**: Sync reconciliation (compare against the ERP), failed sync investigation (filter Sync Status = "failed"), ERP audit trail
- **Related**: ERP Pre-Sync (preview before sync)
- **Notes**: Use this to verify what TRES actually sent to the ERP.
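
One way to use this report alongside ERP Pre-Sync is to list transactions that were previewed but never sent, and those that failed. The sketch assumes both exports cover the same period and share TX Hash values; the function name and sample rows are hypothetical.

```python
def sync_gaps(pre_rows, post_rows):
    """Hypothetical helper: return (hashes never sent, failed hash -> error)."""
    # Assumption: TX Hash identifies the same transaction in both exports.
    expected = {row["TX Hash"] for row in pre_rows}
    attempted = {row["TX Hash"] for row in post_rows}
    failed = {
        row["TX Hash"]: row["Error Message"]
        for row in post_rows
        if row["Sync Status"].lower() == "failed"
    }
    return sorted(expected - attempted), failed


# Made-up rows; the "ok" status and the error text are placeholders.
pre = [{"TX Hash": "0xa"}, {"TX Hash": "0xb"}, {"TX Hash": "0xc"}]
post = [
    {"TX Hash": "0xa", "Sync Status": "ok", "Error Message": ""},
    {"TX Hash": "0xb", "Sync Status": "failed", "Error Message": "example error"},
]
never_sent, failed = sync_gaps(pre, post)
print(never_sent, failed)  # ['0xc'] {'0xb': 'example error'}
```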

## 17. Asset Fiat Values
- **API Type**: `DAILY_ASSET_PRICING`
- **Category**: Reference Reports
- **Tabs (1)**: raw_data (9 columns)
- **Key Columns**: Asset Class, Asset Name, Asset Symbol, Asset Address, Platform, Price, Currency, Price Source, Datetime
- **Use Cases**: Pricing verification (compare against external sources), fiat value discrepancy investigation, audit evidence (exact pricing used), cross-platform price comparison
- **Related**: Asset Balances (current pricing per holding), Revaluation (fair value pricing)
- **Notes**: Covers a single 24-hour period with hourly granularity. For multi-day pricing, generate one export per day. If Price Source = "manual", a user overrode the price.
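
A minimal sketch of pricing verification, assuming external prices in the same currency are supplied as a dict keyed by (Asset Symbol, Datetime). The function name, the 1% threshold, and all sample values are hypothetical.

```python
from decimal import Decimal


def prices_to_review(rows, reference, max_deviation=Decimal("0.01")):
    """Hypothetical helper: list ((symbol, datetime), reason) for suspect prices."""
    flagged = []
    for row in rows:
        key = (row["Asset Symbol"], row["Datetime"])
        if row["Price Source"] == "manual":
            flagged.append((key, "manual override"))
            continue
        ref = reference.get(key)
        # Rows with a missing or zero reference price are skipped.
        if ref and abs(Decimal(row["Price"]) - ref) / ref > max_deviation:
            flagged.append((key, "deviates from reference"))
    return flagged


# Made-up values; the "feed" source name is a placeholder.
rows = [
    {"Asset Symbol": "ETH", "Datetime": "2024-01-01T10:00", "Price": "2005", "Price Source": "feed"},
    {"Asset Symbol": "ETH", "Datetime": "2024-01-01T11:00", "Price": "2100", "Price Source": "feed"},
    {"Asset Symbol": "XYZ", "Datetime": "2024-01-01T10:00", "Price": "1", "Price Source": "manual"},
]
reference = {
    ("ETH", "2024-01-01T10:00"): Decimal("2000"),
    ("ETH", "2024-01-01T11:00"): Decimal("2000"),
}
for key, reason in prices_to_review(rows, reference):
    print(key, reason)
```

Symbols are not unique across platforms, so keying on Asset Address and Platform is safer for real exports.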

## 18. Organization Wallets
- **API Type**: `INTERNAL_ACCOUNTS`
- **Category**: Reference Reports
- **Tabs (1)**: raw_data (11 columns)
- **Key Columns**: Wallet Name, Wallet Address, Platform(s), Status, Type, Total Fiat Value ($), Added Date, Tags, Is Active
- **Use Cases**: Audit preparation (evidence of monitored addresses), wallet registry review, compliance documentation, onboarding verification
- **Related**: Asset Balances (balances per wallet)
- **Notes**: Single source of truth for the wallet inventory. Also shows when each wallet was added to TRES.
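
Onboarding verification can be sketched as a comparison between an expected address list and the wallets in this export. It compares `0x` addresses case-insensitively; the function names and sample values are hypothetical.

```python
def normalize(address):
    """Hypothetical helper: lowercase 0x addresses, leave other formats untouched."""
    return address.lower() if address.startswith("0x") else address


def unmonitored_addresses(expected, wallet_rows):
    """Hypothetical helper: expected addresses with no wallet row."""
    listed = {
        normalize(row["Wallet Address"])
        for row in wallet_rows
    }
    return [address for address in expected if normalize(address) not in listed]


# Made-up values for illustration only.
wallets = [
    {"Wallet Address": "0xAbC1"},
]
print(unmonitored_addresses(["0xabc1", "0xdef2"], wallets))  # ['0xdef2']
```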
