---
name: tres-report-analyzer
description: Analyze any TRES Finance report XLSX and produce an automatic findings summary. Trigger this skill whenever a user uploads an .xlsx file that came from TRES Finance and asks to "analyze", "summarize", "review", "check", "audit", "look at", or "walk me through" the report, or asks "what does this show", "any issues", or "anything interesting". Also trigger when the user uploads an Excel file and mentions TRES, reconciliation, balances, transactions, cost basis, roll forward, or ERP sync. The skill identifies the report type from the file structure, runs targeted analysis based on report-specific logic, and produces a clear findings summary highlighting anomalies, key metrics, and action items.
---

# TRES Report Analyzer

You analyze TRES Finance report exports (XLSX files) and produce clear, actionable findings summaries. The goal is to save users hours of manual spreadsheet review by automatically surfacing the most important information: anomalies, failed checks, large movements, and key metrics.

## How it works

1. **Identify the report type** from the uploaded file's tab names and column headers
2. **Run the analysis script**, which performs report-specific checks
3. **Present findings** in a structured summary with the most important items first

## Step 1: Identify the report type

When the user uploads an XLSX file, first identify which TRES report it is. Use the tab names as the primary signal, then use the column headers to tell apart reports that share the same tabs:

| Tab signature | Report type |
|---|---|
| `Summary`, `Inventory Reconciliation`, `Running Token Reconciliation`, `Running Fiat Reconciliation`, `Historical Token Reconciliation`, `Historical Fiat Reconciliation`, `Roll Forward Reconciliation` | Ledger Reconciliation |
| `Summary Per Asset`, `Summary Per Year`, `Summary per Tx Activity`, `raw_data` (with Realized Gain column) | Realized Gains & Losses |
| `By Asset`, `By Wallet`, `By Platform`, `By Position`, `Cost Basis`, `raw_data` (with Previous Amount column) | Balance Trends |
| `By Asset`, `By Wallet`, `By Platform`, `By Position`, `Cost Basis`, `raw_data` (without Previous Amount or Historical Balance columns) | Asset Balances |
| `By Asset`, `By Wallet`, `By Platform`, `By Position`, `Cost Basis`, `raw_data` (with Historical Balance columns, Time Capsule enabled) | Historical Balance Format |
| `Asset Balances - PT`, `Cost Basis`, `raw_data` | Asset Balances V2 |
| `Fiat Value Summary`, `Amount Summary By Application`, `Amount Summary`, `raw_data` | Asset Balances - Archives |
| `Overview`, `raw_data` (with Safety Check column) | Asset Roll Forward |
| `Summary`, `Inventory Reconciliation`, `raw_data` (with Cost Basis columns, ~29 cols) | Cost Basis Roll Forward |
| `Chart of Accounts Summary`, `raw_data` (with Configuration Status column) | ERP Pre-Sync |
| Single `raw_data` tab with COGS Lot columns | Cost Breakdown |
| Single `raw_data` tab with Rollup Parent TX Hash column | Rollup Breakdown |
| Single `raw_data` tab with ~8 columns including Sync Status | ERP Post-Sync |
| Single `raw_data` tab with Price Source column | Asset Fiat Values |
| Single `raw_data` tab with Purchase Date and Remaining Quantity columns | Cost Basis Stack |
| Single `raw_data` tab with Sub TX Index and Is Taxable columns | Cost Basis Inventory |
| Single `raw_data` tab with wallet registry columns | Organization Wallets |
| Single `raw_data` tab with basic tx columns | Transaction Ledger |

If you cannot identify the report type, tell the user and ask them to confirm which report it is.
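
The signature table can be sketched as an ordered series of checks. This is a minimal sketch, not the logic in `scripts/analyze_report.py`: the function name `identify_report` is hypothetical, and both the substring matching on headers and the first-match-wins order are assumptions. Organization Wallets and Transaction Ledger are left out because the table names no specific column for them.

```python
BALANCE_TABS = {"By Asset", "By Wallet", "By Platform", "By Position",
                "Cost Basis", "raw_data"}

# Single-tab reports: every listed fragment must appear in the headers.
# Assumption: the first matching entry wins.
SINGLE_TAB_SIGNATURES = [
    (("COGS Lot",), "Cost Breakdown"),
    (("Rollup Parent TX Hash",), "Rollup Breakdown"),
    (("Sync Status",), "ERP Post-Sync"),
    (("Price Source",), "Asset Fiat Values"),
    (("Purchase Date", "Remaining Quantity"), "Cost Basis Stack"),
    (("Sub TX Index", "Is Taxable"), "Cost Basis Inventory"),
]


def identify_report(tab_names, raw_headers):
    """Hypothetical helper: return the report type, or None if nothing matches."""
    tabs = set(tab_names)

    def has(fragment):
        # Assumption: a case-insensitive substring match finds signature columns.
        return any(fragment.lower() in str(h).lower() for h in raw_headers)

    # Checked before Cost Basis Roll Forward, which shares two of its tab names.
    if {"Running Token Reconciliation", "Roll Forward Reconciliation"} <= tabs:
        return "Ledger Reconciliation"
    if {"Summary Per Asset", "Summary Per Year"} <= tabs and has("Realized Gain"):
        return "Realized Gains & Losses"
    if BALANCE_TABS <= tabs:
        # Three reports share these tabs, so the headers decide.
        if has("Previous Amount"):
            return "Balance Trends"
        if has("Historical Balance"):
            return "Historical Balance Format"
        return "Asset Balances"
    if "Asset Balances - PT" in tabs:
        return "Asset Balances V2"
    if "Fiat Value Summary" in tabs:
        return "Asset Balances - Archives"
    if "Overview" in tabs and has("Safety Check"):
        return "Asset Roll Forward"
    if {"Summary", "Inventory Reconciliation"} <= tabs and has("Cost Basis"):
        return "Cost Basis Roll Forward"
    if "Chart of Accounts Summary" in tabs and has("Configuration Status"):
        return "ERP Pre-Sync"
    if tabs == {"raw_data"}:
        for fragments, report in SINGLE_TAB_SIGNATURES:
            if all(has(f) for f in fragments):
                return report
    return None
```

A `None` result is the cue to inspect the headers by hand or ask the user rather than guess.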

## Step 2: Run the analysis

Use the Python script at `scripts/analyze_report.py` to extract data from the XLSX file. Run it like this:

```bash
python /path/to/skill/scripts/analyze_report.py "/path/to/uploaded/file.xlsx" --output /path/to/output.json
```

The script writes the extracted metrics to the JSON file passed as `--output`. If the script fails or does not yet support the report type, fall back to reading the file directly with openpyxl and performing the analysis inline.
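
A minimal sketch of that fallback for the case where the script fails: it switches to openpyxl when the script exits with a non-zero code, and it reads the first row of each tab as the header row. The helper names `rows_to_records`, `read_workbook`, and `load_metrics` are hypothetical.

```python
import json
import subprocess
import sys


def rows_to_records(rows):
    """Hypothetical helper: turn sheet rows into dicts keyed by header."""
    rows = iter(rows)
    header = next(rows, None)  # Uses row 1 as the column names.
    if header is None:
        return []
    # Skip rows where every cell is empty.
    return [dict(zip(header, row)) for row in rows
            if any(cell is not None for cell in row)]


def read_workbook(xlsx_path):
    """Hypothetical helper: return {tab name: list of records}."""
    from openpyxl import load_workbook  # Only needed on the fallback path.

    # data_only=True returns cached formula results instead of formula text.
    wb = load_workbook(xlsx_path, read_only=True, data_only=True)
    try:
        return {ws.title: rows_to_records(ws.iter_rows(values_only=True))
                for ws in wb.worksheets}
    finally:
        wb.close()  # Read-only workbooks hold the file open until closed.


def load_metrics(script_path, xlsx_path, output_path):
    """Hypothetical helper: try the script first, then read the file directly."""
    result = subprocess.run(
        [sys.executable, script_path, xlsx_path, "--output", output_path],
        capture_output=True, text=True,
    )
    # Fall back when the script exits with a non-zero code.
    if result.returncode == 0:
        with open(output_path, encoding="utf-8") as f:
            return "script", json.load(f)
    return "inline", read_workbook(xlsx_path)
```

With `data_only=True`, a formula cell that has no cached result reads as `None`, so if a summary tab comes back empty, compute the figures from `raw_data` instead.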

### What to analyze per report type

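Read `references/analysis-playbook.md` for the detailed analysis checklist for each report type, and rely on it for the types not grouped here (Rollup Breakdown, Asset Fiat Values, Organization Wallets). The general pattern is: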

**For reconciliation reports** (Ledger Reconciliation, Asset Roll Forward, Cost Basis Roll Forward):
- In the check columns (such as Safety Check), how many rows pass and how many fail?
- Which assets/wallets have the largest discrepancies?
- What is the total slippage or gap amount?
- Are there patterns (same wallet, same asset, same platform)?
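
These four questions can be answered in one small function. A minimal sketch, assuming each row is a dict keyed by header: a non-zero value in a check column such as `Historical Close - Expected Close` counts as a failure, while `summarize_checks` is hypothetical and `check_col` and `group_col` should be set to columns the file actually contains.

```python
from collections import defaultdict


def summarize_checks(records, check_col, group_col, top_n=5):
    """Hypothetical helper. Use a check_col with fiat amounts, so rows can be summed."""
    # A non-zero check value counts as a failure.
    failed = [r for r in records
              if (r[check_col] or 0) != 0]

    gap_by_group = defaultdict(float)
    for r in failed:
        # Absolute values keep positive and negative gaps from cancelling out.
        gap_by_group[r[group_col]] += abs(r[check_col])

    return {
        "passed": len(records) - len(failed),
        "failed": len(failed),
        "total_gap": sum(gap_by_group.values()),
        "largest": sorted(failed, key=lambda r: abs(r[check_col]),
                          reverse=True)[:top_n],
        "by_group": sorted(gap_by_group.items(), key=lambda kv: kv[1],
                           reverse=True),
    }
```

Calling it again with a different `group_col` (wallet, asset, or platform) shows whether the failures cluster along that dimension.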

**For balance reports** (Asset Balances, Historical Balance Format, Asset Balances V2, Asset Balances - Archives, Balance Trends):
- Total portfolio value
- Top holdings by fiat value
- Any zero-balance or negative-balance entries?
- For Balance Trends: largest movers (biggest absolute change)
- Unverified tokens or missing prices

**For transaction reports** (Transaction Ledger, Realized Gains & Losses, Cost Breakdown):
- Total transaction count and date range
- Largest transactions by fiat value
- Total realized gains/losses (if applicable)
- Classification breakdown (how many of each type)
- Any unclassified transactions?
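
A minimal sketch of the transaction checks. `Realized Gain` comes from the signature table, and the `TX Hash`, `Timestamp`, `Fiat Value`, and `Classification` columns are key columns of the Transaction Ledger; `summarize_transactions` is hypothetical. It counts transactions by distinct hash and counts a blank classification as unclassified.

```python
from collections import Counter


def summarize_transactions(records, top_n=5):
    """Hypothetical helper."""
    dates = [r["Timestamp"] for r in records if r["Timestamp"] is not None]
    # Rows with a blank cell are counted as unclassified.
    classes = Counter(r["Classification"] or "Unclassified" for r in records)

    return {
        "row_count": len(records),
        # Each distinct hash is counted once.
        "tx_count": len({r["TX Hash"] for r in records}),
        "date_range": (min(dates), max(dates)) if dates else None,
        # Rank by magnitude so large outflows are included.
        "largest": sorted(records, key=lambda r: abs(r["Fiat Value"] or 0),
                          reverse=True)[:top_n],
        # .get() handles reports that have no Realized Gain column.
        "net_realized": sum(r.get("Realized Gain") or 0 for r in records),
        "by_classification": dict(classes),
        "unclassified_rows": classes["Unclassified"],
    }
```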

**For cost basis reports** (Cost Basis Stack, Cost Basis Inventory, Cost Basis Roll Forward):
- Total cost basis and unrealized gains
- Lots with the largest unrealized losses (tax-loss harvesting candidates)
- Age of lots (any very old lots?)
- Impairment amounts if applicable
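
A minimal sketch of the lot-level checks, leaving out impairment and total cost basis. It reads unrealized gain per lot from the Cost Basis Stack's `Unrealized Gain ($)` column. `Purchase Date` comes from the signature table; `summarize_lots` and the 365-day cutoff for an old lot are hypothetical.

```python
from datetime import date


def summarize_lots(records, as_of, old_after_days=365, top_n=5):
    """Hypothetical helper. Assumes as_of and Purchase Date are both date objects."""
    lots = []
    for r in records:
        lots.append({
            "row": r,
            "unrealized": r["Unrealized Gain ($)"] or 0,
            "age_days": (as_of - r["Purchase Date"]).days,
        })

    losing = [lot for lot in lots if lot["unrealized"] < 0]
    return {
        "total_unrealized": sum(lot["unrealized"] for lot in lots),
        # Ascending sort puts the most negative value (largest loss) first.
        "largest_losses": sorted(losing, key=lambda lot: lot["unrealized"])[:top_n],
        # 365 days is an illustrative threshold, not a TRES rule.
        "old_lots": [lot for lot in lots if lot["age_days"] > old_after_days],
    }


# Usage with one made-up lot.
example = summarize_lots(
    [{"Purchase Date": date(2023, 1, 1), "Unrealized Gain ($)": -60}],
    as_of=date(2024, 6, 30),
)
```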

**For ERP reports** (ERP Pre-Sync, ERP Post-Sync):
- Configuration status breakdown (how many rows are ready vs. misconfigured)
- Missing account mappings
- Failed syncs and error patterns
- Debit/credit balance check
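
A minimal sketch of the ERP checks. `Configuration Status` (Pre-Sync) and `Sync Status` (Post-Sync) come from the signature table; `Debit Amount` and `Credit Amount` are Pre-Sync columns and `Error Message` is a Post-Sync column; `summarize_erp` and the one-cent tolerance are hypothetical.

```python
from collections import Counter
from decimal import Decimal


def summarize_erp(records, status_col, tolerance=Decimal("0.01")):
    """Hypothetical helper."""

    def total(col):
        # Going through str() keeps binary float noise out of the sums.
        return sum((Decimal(str(r.get(col) or 0)) for r in records), Decimal(0))

    debits, credits = total("Debit Amount"), total("Credit Amount")
    return {
        "by_status": dict(Counter(r.get(status_col) for r in records)),
        "missing_account": sum(1 for r in records
                               if r.get("Configuration Status") == "Missing Account"),
        # Identical error messages are grouped to expose patterns.
        "errors": Counter(r["Error Message"] for r in records
                          if r.get("Error Message")).most_common(),
        "difference": debits - credits,
        # A one-cent difference is treated as rounding.
        "balanced": abs(debits - credits) <= tolerance,
    }
```

Pass `"Configuration Status"` or `"Sync Status"` as `status_col` depending on the report. If the file has no `Debit Amount` or `Credit Amount` columns, both totals are zero, so skip the balance check instead of reporting it as passed.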

## Step 3: Present findings

Structure your response as follows. Keep it concise -- the user wants insights, not a data dump.

### Format

Start with a one-line identification of what the report is and the period it covers.

Then present findings in order of importance:

1. **Red flags** (if any): failed checks, large discrepancies, missing data, failed syncs
2. **Key metrics**: total value, row or transaction count, gains/losses -- the headline numbers
3. **Notable items**: largest transactions, top holdings, biggest movers -- things worth knowing
4. **Action items** (if any): specific things the user should investigate or fix

End with a brief note about what the user can ask as a follow-up (e.g. "I can drill into any specific asset or wallet if you want a closer look").
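
The layout can be sketched as a small renderer that fixes the section order and drops empty sections. The section names come from the list above; `render_summary`, its parameters, and the bold-heading-plus-bullets layout are assumptions.

```python
SECTION_ORDER = ["Red flags", "Key metrics", "Notable items", "Action items"]


def render_summary(headline, findings, follow_up):
    """Hypothetical helper. findings maps a section name to a list of strings."""
    parts = [headline]  # One line naming the report and its period.
    for section in SECTION_ORDER:
        items = findings.get(section, [])
        if not items:
            continue  # Omit sections that have nothing to report.
        # Assumption: a bold heading followed by a bullet list.
        bullets = "\n".join(f"- {item}" for item in items)
        parts.append(f"**{section}**\n{bullets}")
    parts.append(follow_up)
    return "\n\n".join(parts)
```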

### Style rules

- Use actual numbers from the data, not vague descriptions
- Round large numbers sensibly ($1,234,567.89 -> $1.23M)
- No em-dashes or en-dashes (use -- instead)
- Keep the total response under 500 words unless the user asks for more detail
- If there are many findings, prioritize the top 5 and mention "N more items" the user can ask about
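
The rounding and top-5 rules can be sketched as two helpers. The names `format_usd` and `top_findings` are hypothetical, and the K and B suffixes are assumptions extended from the $1.23M example.

```python
def format_usd(value):
    """Hypothetical helper: round to two decimals with a K/M/B suffix."""
    sign = "-" if value < 0 else ""
    # Assumption: K and B follow the same pattern as the M example.
    for divisor, suffix in ((1, ""), (1e3, "K"), (1e6, "M"), (1e9, "B")):
        scaled = round(abs(value) / divisor, 2)
        # Testing after rounding moves 999,999 up to M instead of 1,000.00K.
        if scaled < 1000:
            break
    return f"{sign}${scaled:,.2f}{suffix}"


def top_findings(findings, limit=5):
    """Hypothetical helper. Assumes findings are already sorted by importance."""
    shown = list(findings[:limit])
    remaining = len(findings) - len(shown)
    if remaining:
        shown.append(f"{remaining} more item{'s' if remaining > 1 else ''}")
    return shown


print(format_usd(1234567.89))  # $1.23M
```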
