# Report Analysis Playbook

Detailed analysis checklists for each TRES Finance report type. Identify the report type first, then follow its checklist.

---

## Ledger Reconciliation (RECONCILIATION_LEDGER)

This is the most complex report, with 7 tabs and 57 columns. Analyze it top-down: start from the Summary tab and drill down only where checks fail.

### Summary tab
- Read all 12 attribute rows. The key row is **Check**: if the Running and Historical checks are both zero, the org is fully reconciled.
- Report: total Running Fiat closing balance, total Historical Fiat closing balance, and whether the check passes.

### Inventory Reconciliation tab
- Count assets where Check (T) or Check ($) is non-zero. These are the assets with inventory discrepancies.
- Report: number of assets that pass vs. fail, and the top 3 failing assets by absolute check amount.
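
A minimal sketch of this pass/fail count, assuming each row is loaded as a dict with numeric check values, keyed by asset. The tolerance and ranking on `Check ($)` are assumptions, and the sample rows are made up.

```python
TOL = 1e-9  # assumption: smaller values are treated as float residue, not a failure


def inventory_summary(rows, top_n=3):
    """Hypothetical helper: return (pass count, fail count, worst assets)."""
    # An asset fails if either its token check or its fiat check is non-zero.
    failing = [
        (asset, r) for asset, r in rows.items()
        if abs(r["Check (T)"]) > TOL or abs(r["Check ($)"]) > TOL
    ]
    # Assumption: rank on the fiat check, since token units differ per asset.
    worst = sorted(failing, key=lambda pair: abs(pair[1]["Check ($)"]), reverse=True)
    return len(rows) - len(failing), len(failing), [asset for asset, _ in worst[:top_n]]


# Made-up rows, keyed by asset.
rows = {
    "BTC": {"Check (T)": 0.0, "Check ($)": 0.0},
    "ETH": {"Check (T)": -0.5, "Check ($)": -1200.0},
    "USDC": {"Check (T)": 0.0, "Check ($)": 3.5},
}
print(inventory_summary(rows))  # (1, 2, ['ETH', 'USDC'])
```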

### Running Token Reconciliation tab
- Check (T) column: count non-zero entries. A non-zero value means Opening + Inflows - Outflows - Fees != Closing for that asset.
- Report: number of passing vs. failing assets.
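
To sanity-check the column, the identity can be recomputed independently. This sketch takes the terms in the formula as arguments, with outflows and fees passed as positive numbers, and signs the gap as closing minus expected.

```python
from decimal import Decimal


def running_check(opening, inflows, outflows, fees, closing):
    """Hypothetical helper: closing balance minus the expected closing balance."""
    # Outflows and fees are passed as positives.
    expected = opening + inflows - outflows - fees
    return closing - expected


# Made-up values: 10 + 2.5 - 4 - 0.1 = 8.4, which matches closing.
balanced = {
    "opening": Decimal("10"),
    "inflows": Decimal("2.5"),
    "outflows": Decimal("4"),
    "fees": Decimal("0.1"),
    "closing": Decimal("8.4"),
}
print(running_check(**balanced) == 0)  # True
```

Building `Decimal` values from strings keeps binary rounding error from showing up as a false failure.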

### Running Fiat Reconciliation tab
- Same check as the Running Token Reconciliation tab, in fiat. A non-zero Check ($) means the fiat flow does not balance.
- Report: number of passing vs. failing assets, and the total fiat gap.
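
The total gap can be read as a net or an absolute sum, and offsetting errors cancel in the net figure. A small sketch that reports both, assuming a half-cent tolerance and made-up check values:

```python
TOL = 0.005  # assumption: ignore gaps of half a cent or less


def fiat_gap(checks):
    """Hypothetical helper: summarize a list of Check ($) values."""
    failing = [c for c in checks if abs(c) > TOL]
    return {
        "pass": len(checks) - len(failing),
        "fail": len(failing),
        "net": sum(failing),  # opposite-signed gaps cancel here
        "absolute": sum(abs(c) for c in failing),  # they do not cancel here
    }


print(fiat_gap([0.0, 500.0, -500.0, 25.0]))
# {'pass': 1, 'fail': 3, 'net': 25.0, 'absolute': 1025.0}
```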

### Historical Token Reconciliation tab
- Check Open (T) and Check Close (T): a non-zero value means the on-chain balance differs from the book balance.
- Report: how many assets have open drift vs. close drift, and the largest drift amounts.
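
One way to tally open and close drift separately, with rows keyed by asset, numeric check values, and an arbitrary tolerance (sample rows are made up):

```python
def drift_summary(rows, top_n=3, tol=1e-9):
    """Hypothetical helper: count and rank drift for each check column."""
    summary = {}
    for col in ("Check Open (T)", "Check Close (T)"):
        # The tolerance is an assumption.
        drifting = [(asset, r[col]) for asset, r in rows.items() if abs(r[col]) > tol]
        # Largest magnitude first, keeping the original sign in the output.
        drifting.sort(key=lambda pair: abs(pair[1]), reverse=True)
        summary[col] = {"count": len(drifting), "largest": drifting[:top_n]}
    return summary


rows = {
    "BTC": {"Check Open (T)": 0.0, "Check Close (T)": 0.0},
    "ETH": {"Check Open (T)": 0.0, "Check Close (T)": -2.0},
    "SOL": {"Check Open (T)": 5.0, "Check Close (T)": 5.0},
}
summary = drift_summary(rows)
print(summary["Check Close (T)"])
# {'count': 2, 'largest': [('SOL', 5.0), ('ETH', -2.0)]}
```

The ranking is in token units, so amounts are not directly comparable across assets.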

### Historical Fiat Reconciliation tab
- Same checks and reporting as the Historical Token Reconciliation tab, in fiat terms.

### Roll Forward Reconciliation tab
- "Historical Close - Expected Close" column: non-zero means the roll-forward does not balance for that wallet+asset.
- Report: number of balance IDs that pass vs. fail, top 5 largest discrepancies, and whether they cluster on specific wallets or platforms.
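
Clustering can be spotted by counting failures per wallet and per platform. In this sketch `balance_id`, `wallet`, and `platform` are the example's own keys, not export column names; the tolerance and the sample rows are assumptions.

```python
from collections import Counter

GAP = "Historical Close - Expected Close"


def roll_forward_failures(rows, top_n=5, tol=1e-9):
    """Hypothetical helper: pass/fail counts, largest gaps, and clustering."""
    failing = [r for r in rows if abs(r[GAP]) > tol]  # tol is an assumption
    top = sorted(failing, key=lambda r: abs(r[GAP]), reverse=True)[:top_n]
    # "balance_id", "wallet", and "platform" are this example's own keys.
    return {
        "pass": len(rows) - len(failing),
        "fail": len(failing),
        "top": [r["balance_id"] for r in top],
        "by_wallet": Counter(r["wallet"] for r in failing).most_common(),
        "by_platform": Counter(r["platform"] for r in failing).most_common(),
    }


rows = [
    {"balance_id": "b1", "wallet": "w1", "platform": "ethereum", GAP: 0.0},
    {"balance_id": "b2", "wallet": "w2", "platform": "solana", GAP: -3.0},
    {"balance_id": "b3", "wallet": "w2", "platform": "solana", GAP: 7.0},
    {"balance_id": "b4", "wallet": "w1", "platform": "ethereum", GAP: 1.0},
]
report = roll_forward_failures(rows)
print(report["by_wallet"])  # [('w2', 2), ('w1', 1)]
```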

### raw_data tab (if present)
- Slippage (T) and Slippage ($): filter for non-zero. Report count and total.
- Has Price?: count False entries. Missing pricing causes fiat check gaps.
- Look for patterns: same wallet, same platform, same asset recurring in failures.
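
These filters can be run in a single pass. The sketch uses its own `wallet` and `asset` keys (not export column names), treats either slippage or a missing price as a failure, and uses made-up rows.

```python
from collections import Counter


def raw_data_flags(rows, tol=1e-9):
    """Hypothetical helper: slippage totals, missing prices, repeat offenders."""
    slip_count, slip_fiat, unpriced = 0, 0.0, 0
    offenders = Counter()
    for r in rows:
        slipped = abs(r["Slippage (T)"]) > tol or abs(r["Slippage ($)"]) > tol
        # Compare as text: bool("False") is True, so a plain cast would miscount.
        no_price = str(r["Has Price?"]).strip().lower() == "false"
        if slipped:
            slip_count += 1
            slip_fiat += r["Slippage ($)"]
        if no_price:
            unpriced += 1
        if slipped or no_price:
            # This example's own keys; each row is counted at most once.
            offenders[(r["wallet"], r["asset"])] += 1
    repeats = [key for key, n in offenders.most_common() if n > 1]
    return slip_count, slip_fiat, unpriced, repeats


cols = ("wallet", "asset", "Slippage (T)", "Slippage ($)", "Has Price?")
rows = [dict(zip(cols, values)) for values in [
    ("w1", "ETH", 0.1, 250.0, "True"),
    ("w1", "ETH", 0.0, 0.0, "False"),
    ("w2", "BTC", 0.0, 0.0, True),
]]
print(raw_data_flags(rows))  # (1, 250.0, 1, [('w1', 'ETH')])
```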

---

## Asset Roll Forward (ASSET_ROLL_FORWARD)

### Overview tab
- Summarize total inflows, outflows, fees across the period.

### raw_data tab
- **Safety Check column**: count True vs. False. False means Opening + Inflows - Outflows - Fees != Closing.
- Report: total rows, pass rate, and list the failing rows (asset + wallet + gap amount).
- Top 5 assets by absolute inflow volume.
- Top 5 assets by absolute outflow volume.
- Flag rows where Internal Transfers (T) is significant, and report the total internal transfer volume.
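
A rough sketch of the pass rate, failing-row list, and top-asset ranking. It assumes Safety Check is already parsed to a boolean, that the other column names match those used here, and that outflows and fees are positive; the rows are made up.

```python
from collections import defaultdict


def safety_report(rows):
    """Hypothetical helper: return (pass rate, [(asset, wallet, gap), ...])."""
    failing = []
    for r in rows:
        if not r["Safety Check"]:  # assumption: a real bool, not a string
            expected = r["Opening"] + r["Inflows"] - r["Outflows"] - r["Fees"]
            failing.append((r["Asset"], r["Wallet"], r["Closing"] - expected))
    pass_rate = (len(rows) - len(failing)) / len(rows) if rows else None
    return pass_rate, failing


def top_assets(rows, column, n=5):
    """Hypothetical helper: sum absolute volume per asset across wallets, then rank."""
    totals = defaultdict(float)
    for r in rows:
        totals[r["Asset"]] += abs(r[column])
    return sorted(totals.items(), key=lambda kv: kv[1], reverse=True)[:n]


# Assumed column names, except Safety Check.
cols = ("Asset", "Wallet", "Opening", "Inflows", "Outflows", "Fees",
        "Closing", "Safety Check")
rows = [dict(zip(cols, values)) for values in [
    ("ETH", "w1", 10, 5, 2, 1, 12, True),
    ("ETH", "w2", 0, 4, 0, 0, 3, False),
    ("BTC", "w1", 1, 6, 0, 0, 7, True),
]]
print(safety_report(rows)[1])       # [('ETH', 'w2', -1)]
print(top_assets(rows, "Inflows"))  # [('ETH', 9.0), ('BTC', 6.0)]
```

Aggregating before ranking matters because one asset can span several wallet rows.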

---

## Cost Basis Roll Forward (COST_BASIS_ROLL_FORWARD)

### Summary tab
- Opening vs. closing total cost basis.
- Total realized gains during the period.
- Check: confirm whether the roll-forward balances.

### Inventory Reconciliation tab
- Same structure as Ledger Reconciliation's Inventory tab. Count pass/fail by asset.

### raw_data tab
- Top 5 assets by realized gains (positive).
- Top 5 assets by realized losses (negative).
- Any rows where check columns are non-zero.
- Total unrealized gains change across the period.
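
The two top-5 lists can come from one per-asset total. This sketch assumes `Asset` and `Realized Gains` column names, losses stored as negative values, and netting per asset before ranking; the rows are made up.

```python
from collections import defaultdict


def top_gains_and_losses(rows, n=5):
    """Hypothetical helper: rank assets by net realized gain and net realized loss."""
    net = defaultdict(float)
    for r in rows:
        # Assumed column names; losses are assumed to be negative.
        net[r["Asset"]] += r["Realized Gains"]
    ranked = sorted(net.items(), key=lambda kv: kv[1])  # most negative first
    losses = [kv for kv in ranked if kv[1] < 0][:n]
    gains = [kv for kv in reversed(ranked) if kv[1] > 0][:n]
    return gains, losses


rows = [
    {"Asset": "ETH", "Realized Gains": 300.0},
    {"Asset": "ETH", "Realized Gains": -100.0},
    {"Asset": "BTC", "Realized Gains": 50.0},
    {"Asset": "SOL", "Realized Gains": -75.0},
]
gains, losses = top_gains_and_losses(rows)
print(gains)   # [('ETH', 200.0), ('BTC', 50.0)]
print(losses)  # [('SOL', -75.0)]
```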

---

## Realized Gains & Losses (EXTENDED_RAW_TRANSACTIONS)

### Summary Per Year tab
- Total realized gains/losses per year. Highlight the year being analyzed.

### Summary Per Asset tab
- Top 5 assets by realized gains and top 5 by realized losses.
- Total transaction count per asset.

### Summary per Tx Activity tab
- Breakdown by classification (trade, transfer, fee, etc.).

### raw_data tab
- Total transaction count and date range covered.
- Largest single transaction by fiat value.
- Total realized gains vs. losses.
- Count of transactions missing cost basis data.
- Count of unclassified transactions.
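
These metrics might be gathered as follows. The sketch expects timestamps loaded as ISO-formatted strings and blank cells loaded as `None`, and the rows are made up.

```python
def realized_summary(rows):
    """Hypothetical helper: headline metrics for a non-empty raw_data tab."""
    dates = [r["Timestamp"] for r in rows]  # ISO strings sort chronologically
    realized = [
        r["Realized Gain ($)"] for r in rows if r["Realized Gain ($)"] is not None
    ]
    return {
        "count": len(rows),
        "range": (min(dates), max(dates)),
        "largest": max(rows, key=lambda r: abs(r["Fiat Value"]))["TX Hash"],
        "gains": sum(x for x in realized if x > 0),
        "losses": sum(x for x in realized if x < 0),
        # Test for None explicitly: a cost basis of 0 is present, not missing.
        "missing_cost_basis": sum(r["Cost Basis ($)"] is None for r in rows),
        "unclassified": sum(not r["Classification"] for r in rows),
    }


cols = ("TX Hash", "Timestamp", "Fiat Value", "Realized Gain ($)", "Cost Basis ($)",
        "Classification")
rows = [dict(zip(cols, values)) for values in [
    ("0xa", "2024-03-01", 900.0, 120.0, 780.0, "trade"),
    ("0xb", "2024-01-15", -1500.0, -40.0, 0.0, "trade"),
    ("0xc", "2024-02-10", 10.0, None, None, ""),
]]
summary = realized_summary(rows)
print(summary["largest"], summary["missing_cost_basis"])  # 0xb 1
```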

---

## Asset Balances (RAW_BALANCES) / Historical Balance Format (HISTORICAL_BALANCE) / Asset Balances V2 (RAW_BALANCES_V2)

### Pivot tabs (By Asset, By Wallet, By Platform, etc.)
- Total portfolio fiat value.
- Top 10 holdings by fiat value.
- Number of unique assets, wallets, platforms.

### raw_data tab
- Any negative balances? Report them.
- Any zero-balance entries with non-zero cost basis? These are fully disposed assets that still carry cost basis in the ledger.
- Count unverified tokens (Is Verified = False).
- Count entries with missing prices (fiat value = 0 but token amount > 0).
- Reconciliation Status breakdown: how many Reconciled vs. Not Reconciled.
- Total unrealized gains/losses.
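
The row-level checks above translate into simple predicates. A sketch, with Is Verified loaded as a boolean and made-up rows:

```python
from collections import Counter


def balance_flags(rows):
    """Hypothetical helper: data-quality flags for a balances export."""
    return {
        "negative": [r["Asset Symbol"] for r in rows if r["Amount (T)"] < 0],
        "zero_with_cost_basis": [
            r["Asset Symbol"] for r in rows
            if r["Amount (T)"] == 0 and r["Cost Basis ($)"] != 0
        ],
        "unverified": sum(not r["Is Verified"] for r in rows),
        # A positive holding with zero fiat value suggests a missing price.
        "missing_price": sum(
            r["Fiat Value ($)"] == 0 and r["Amount (T)"] > 0 for r in rows
        ),
        "status": dict(Counter(r["Reconciliation Status"] for r in rows)),
    }


cols = ("Asset Symbol", "Amount (T)", "Fiat Value ($)", "Cost Basis ($)", "Is Verified",
        "Reconciliation Status")
rows = [dict(zip(cols, values)) for values in [
    ("ETH", -1.0, -2000.0, 0.0, True, "Not Reconciled"),
    ("BTC", 0.0, 0.0, 500.0, True, "Reconciled"),
    ("XYZ", 40.0, 0.0, 0.0, False, "Reconciled"),
]]
flags = balance_flags(rows)
print(flags["negative"], flags["zero_with_cost_basis"])  # ['ETH'] ['BTC']
```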

---

## Asset Balances - Archives (ARCHIVED_BALANCES)

### Summary tabs
- Total fiat value at the snapshot date.
- Top holdings.

### raw_data tab
- Date range of snapshots present.
- Compare the earliest and latest snapshots: which assets grew the most, and which declined?
- Any assets that appeared or disappeared between snapshots.
- Historical vs. Running balance comparison: count discrepancies.
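
The earliest-vs.-latest comparison reduces to set operations on the two snapshots. This sketch assumes `Date`, `Asset`, and `Fiat Value` column names, ISO dates, and growth measured in fiat; the rows are made up.

```python
from collections import defaultdict


def compare_snapshots(rows):
    """Hypothetical helper: diff the earliest and latest snapshots."""
    dates = sorted({r["Date"] for r in rows})  # assumption: ISO date strings
    first, last = defaultdict(float), defaultdict(float)
    for r in rows:
        if r["Date"] == dates[0]:
            first[r["Asset"]] += r["Fiat Value"]
        if r["Date"] == dates[-1]:
            last[r["Asset"]] += r["Fiat Value"]
    # Change for assets present in both snapshots, biggest increase first.
    changes = sorted(
        ((a, last[a] - first[a]) for a in first.keys() & last.keys()),
        key=lambda kv: kv[1],
        reverse=True,
    )
    appeared = sorted(last.keys() - first.keys())
    disappeared = sorted(first.keys() - last.keys())
    return changes, appeared, disappeared


cols = ("Date", "Asset", "Fiat Value")  # assumed column names
rows = [dict(zip(cols, values)) for values in [
    ("2024-01-31", "BTC", 100.0),
    ("2024-01-31", "ETH", 80.0),
    ("2024-01-31", "DOT", 5.0),
    ("2024-03-31", "BTC", 150.0),
    ("2024-03-31", "ETH", 60.0),
    ("2024-03-31", "SOL", 20.0),
]]
print(compare_snapshots(rows))
# ([('BTC', 50.0), ('ETH', -20.0)], ['SOL'], ['DOT'])
```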

---

## Balance Trends (BALANCE_TRENDS)

### raw_data tab
- Everything from the Asset Balances analysis, PLUS:
- Largest positive movers: top 5 by Amount Change (T) or Fiat Value Change ($).
- Largest negative movers: top 5 by decline.
- Any assets that went from positive to zero (fully withdrawn/sold).
- Any new assets that appeared (previous = 0, current > 0).
- Price impact: compare Previous Fiat Value to the current fiat value, separating the part caused by price change from the part caused by quantity change.
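
One common way to separate the two effects is to value the quantity change at the previous price and the price change at the current quantity. That convention is an assumption here (other splits assign the cross term differently), as are the implied unit prices and the sample numbers.

```python
def split_value_change(prev_qty, prev_value, cur_qty, cur_value):
    """Hypothetical helper: return (quantity effect, price effect)."""
    if prev_qty == 0 or cur_qty == 0:
        # No implied price on one side; assumption: attribute it all to quantity.
        return cur_value - prev_value, 0.0
    prev_price = prev_value / prev_qty
    cur_price = cur_value / cur_qty
    quantity_effect = (cur_qty - prev_qty) * prev_price
    price_effect = (cur_price - prev_price) * cur_qty
    # The two effects sum to cur_value - prev_value.
    return quantity_effect, price_effect


# Made-up position: 10 units at 100 becomes 12 units at 110.
print(split_value_change(10, 1000.0, 12, 1320.0))  # (200.0, 120.0)
```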

---

## Cost Basis Stack Per Wallet (COST_BASIS_STACK_PER_ACCOUNT)

### raw_data tab
- Total lot count.
- Total cost basis and total unrealized gains.
- Top 5 lots by unrealized loss (tax-loss harvesting candidates).
- Top 5 lots by unrealized gain.
- Oldest lots (by Purchase Date).
- Any lots with impairment? Total impairment amount.
- Breakdown by Cost Basis Method (FIFO, LIFO, etc.).
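
A possible way to rank lots, using Unrealized Gain ($) (negative for losses), Purchase Date loaded as ISO dates, the example's own `lot` label (not an export column), and made-up rows:

```python
from collections import Counter

GAIN = "Unrealized Gain ($)"


def lot_summary(lots, n=5):
    """Hypothetical helper: rank lots by unrealized result and by age."""
    # "lot" is this example's own label.
    by_result = sorted(lots, key=lambda r: r[GAIN])  # worst loss first
    by_age = sorted(lots, key=lambda r: r["Purchase Date"])  # oldest first
    return {
        "top_losses": [r["lot"] for r in by_result if r[GAIN] < 0][:n],
        "top_gains": [r["lot"] for r in reversed(by_result) if r[GAIN] > 0][:n],
        "oldest": [r["lot"] for r in by_age[:n]],
        "methods": dict(Counter(r["Cost Basis Method"] for r in lots)),
    }


cols = ("lot", GAIN, "Purchase Date", "Cost Basis Method")
lots = [dict(zip(cols, values)) for values in [
    ("lot1", -40.0, "2023-06-01", "FIFO"),
    ("lot2", 300.0, "2021-02-01", "FIFO"),
    ("lot3", -90.0, "2022-11-15", "LIFO"),
]]
summary = lot_summary(lots)
print(summary["top_losses"])  # ['lot3', 'lot1']
```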

---

## Cost Basis Inventory (COST_BASIS_INVENTORY)

### raw_data tab
- Total inventory entries.
- Breakdown by Is Taxable (taxable vs. non-taxable acquisitions).
- Breakdown by Is Internal Transfer.
- Any duplicate-looking entries (same TX Hash, same asset, very close timestamps)?
- Total quantity and cost across all inventory.
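
The duplicate check can group by TX Hash and asset, then look at gaps between consecutive timestamps. `asset` and `time` (an ISO string) are the example's own keys, not export column names; the 60-second window and the sample rows are assumptions in this sketch.

```python
from collections import defaultdict
from datetime import datetime, timedelta


def near_duplicates(rows, window=timedelta(seconds=60)):  # window is an assumption
    """Hypothetical helper: (TX Hash, asset) pairs with closely spaced entries."""
    groups = defaultdict(list)
    for r in rows:
        # "asset" and "time" are this example's own keys.
        key = (r["TX Hash"], r["asset"])
        groups[key].append(datetime.fromisoformat(r["time"]))
    flagged = []
    for key, times in groups.items():
        times.sort()
        # After sorting, the smallest gap is always between neighbors.
        if any(later - earlier <= window for earlier, later in zip(times, times[1:])):
            flagged.append(key)
    return flagged


rows = [
    {"TX Hash": "0xa", "asset": "ETH", "time": "2024-01-01T10:00:00"},
    {"TX Hash": "0xa", "asset": "ETH", "time": "2024-01-01T10:00:05"},
    {"TX Hash": "0xa", "asset": "USDC", "time": "2024-01-01T10:00:00"},
]
print(near_duplicates(rows))  # [('0xa', 'ETH')]
```

Treat matches as candidates for review, since one transaction can legitimately move the same asset more than once.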

---

## Transaction Ledger (BASIC_RAW_TRANSACTIONS)

### raw_data tab
- Total transaction count and date range.
- Classification breakdown (trade, transfer, fee, deposit, withdrawal, etc.).
- Top 5 transactions by fiat value.
- Count of internal vs. external transactions.
- Transaction volume by day/week (spot unusual spikes).
- Any unclassified transactions? Count and list.
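
One simple way to spot spikes is to compare each day's transaction count to the median day. Measuring volume as a count and the 3x threshold are assumptions, and the dates are made up.

```python
from collections import Counter
from statistics import median


def volume_spikes(dates, factor=3):  # factor is an assumed threshold
    """Hypothetical helper: days whose count exceeds factor x the median day."""
    per_day = Counter(dates)
    if not per_day:
        return []
    # Only days with at least one transaction contribute to the baseline.
    baseline = median(per_day.values())
    return sorted(day for day, count in per_day.items() if count > factor * baseline)


dates = (["2024-01-01"] * 2 + ["2024-01-02"] * 3
         + ["2024-01-03"] * 2 + ["2024-01-04"] * 20)
print(volume_spikes(dates))  # ['2024-01-04']
```

The median is used instead of the mean because a large spike barely moves it.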

---

## Cost Breakdown (COST_BREAKDOWN_RAW_TRANSACTIONS)

### raw_data tab
- Everything from the Transaction Ledger analysis, PLUS:
- Count of disposal transactions with lot detail.
- Verify that lot ordering matches the declared method (FIFO = oldest lots consumed first).
- Any disposals with missing lot data?
- Cross-wallet lot consumption: how many disposals used lots acquired in a different wallet?
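
A FIFO check can replay consumptions in order and flag any that skip an older lot with quantity still left. This sketch assumes a single asset in a single lot pool, a complete list of lots with their starting quantities, and consumptions sorted by disposal time (oldest lot first within a disposal); the data shapes and values are made up.

```python
def fifo_violations(lots, consumptions, tol=1e-12):
    """Hypothetical helper: disposal IDs that skipped an older open lot.

    Assumed shapes:
      lots: {lot_id: (acquired ISO date, quantity)}
      consumptions: [(disposal_id, lot_id, quantity), ...] in chronological order
    """
    remaining = {lot_id: qty for lot_id, (_, qty) in lots.items()}
    violations = []
    for disposal_id, lot_id, qty in consumptions:
        acquired = lots[lot_id][0]
        # FIFO is broken if a strictly older lot still has quantity left.
        if any(date < acquired and remaining[other] > tol
               for other, (date, _) in lots.items()):
            violations.append(disposal_id)
        remaining[lot_id] -= qty
    return violations


lots = {
    "A": ("2024-01-01", 2.0),
    "B": ("2024-02-01", 3.0),
    "C": ("2024-03-01", 1.0),
}
# d2 draws from C while B still holds 2 units.
consumptions = [("d1", "A", 2.0), ("d1", "B", 1.0), ("d2", "C", 1.0)]
print(fifo_violations(lots, consumptions))  # ['d2']
```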

---

## Rollup Breakdown (ROLLUP_BREAKDOWN)

### raw_data tab
- Count of original transactions vs. rollup parents.
- Verify that the individual transaction amounts sum to their rollup total.
- Date range of the underlying transactions.
- Largest rollup group (the most individual transactions behind one rollup).
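
The sum check might look like this, assuming each original transaction can be linked to its parent by a rollup ID. The input shapes and values are made up for illustration.

```python
from collections import Counter, defaultdict
from decimal import Decimal


def check_rollups(parents, children):
    """Hypothetical helper: return (mismatched rollups, largest group).

    Assumed shapes:
      parents: {rollup_id: total}
      children: [(rollup_id, amount), ...]
    """
    sums = defaultdict(Decimal)  # Decimal() is zero
    for rollup_id, amount in children:
        sums[rollup_id] += amount
    # Gap is the rollup total minus the sum of its underlying transactions.
    mismatches = {
        rollup_id: total - sums[rollup_id]
        for rollup_id, total in parents.items()
        if total != sums[rollup_id]
    }
    largest = Counter(rollup_id for rollup_id, _ in children).most_common(1)
    return mismatches, largest


parents = {"r1": Decimal("0.3"), "r2": Decimal("5")}
children = [("r1", Decimal("0.1")), ("r1", Decimal("0.2")), ("r2", Decimal("4"))]
print(check_rollups(parents, children))  # ({'r2': Decimal('1')}, [('r1', 2)])
```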

---

## ERP Pre-Sync (PRE_SYNC_JOURNAL)

### Chart of Accounts Summary tab
- List all accounts and their debit/credit totals.
- Verify debits = credits (balanced books).

### raw_data tab
- Configuration Status breakdown: count Ready vs. Missing Account vs. Missing Fiat Value vs. other statuses.
- List all transactions with "Missing Account" status.
- Count transactions without fiat values.
- Any duplicate journal entries (the same TX Hash appearing multiple times with the same account)?
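
A sketch of the status breakdown and duplicate check, using the example's own `account` key (not an export column name) with blank accounts loaded as `None`, and made-up rows (including the unrecognized status value):

```python
from collections import Counter

KNOWN = {"Ready", "Missing Account", "Missing Fiat Value"}


def pre_sync_summary(rows):
    """Hypothetical helper: status counts, blocked transactions, duplicates."""
    # Anything outside the named statuses is grouped under "Other".
    statuses = Counter(
        r["Configuration Status"] if r["Configuration Status"] in KNOWN else "Other"
        for r in rows
    )
    missing_account = [
        r["TX Hash"] for r in rows if r["Configuration Status"] == "Missing Account"
    ]
    # "account" is this example's own key; rows without an account are skipped.
    pairs = Counter((r["TX Hash"], r["account"]) for r in rows if r["account"])
    duplicates = [pair for pair, n in pairs.items() if n > 1]
    return dict(statuses), missing_account, duplicates


cols = ("TX Hash", "account", "Configuration Status")
rows = [dict(zip(cols, values)) for values in [
    ("0xa", "1000", "Ready"),
    ("0xa", "1000", "Ready"),
    ("0xb", None, "Missing Account"),
    ("0xc", "2000", "SomeOtherStatus"),
]]
statuses, missing_account, duplicates = pre_sync_summary(rows)
print(duplicates)  # [('0xa', '1000')]
```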

---

## ERP Post-Sync (POST_SYNC_JOURNAL)

### raw_data tab
- Sync Status breakdown: count Synced vs. Failed vs. Pending.
- List all failed syncs with their error messages.
- Date range of synced entries.
- Verify total debits = total credits across all synced entries.
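
The balance check should include synced entries only. A minimal sketch, using the example's own `tx`, `debit`, `credit`, and `error` keys (not export column names) and made-up rows:

```python
from collections import Counter
from decimal import Decimal


def post_sync_summary(rows):
    """Hypothetical helper: status counts, failures, and debit/credit difference."""
    synced = [r for r in rows if r["Sync Status"] == "Synced"]
    # "tx", "debit", "credit", and "error" are this example's own keys.
    debits = sum((r["debit"] for r in synced), Decimal("0"))
    credits = sum((r["credit"] for r in synced), Decimal("0"))
    return {
        "status": dict(Counter(r["Sync Status"] for r in rows)),
        "failed": [(r["tx"], r["error"]) for r in rows
                   if r["Sync Status"] == "Failed"],
        "difference": debits - credits,  # zero means the synced entries balance
    }


cols = ("tx", "Sync Status", "debit", "credit", "error")
rows = [dict(zip(cols, values)) for values in [
    ("0xa", "Synced", Decimal("100"), Decimal("0"), ""),
    ("0xa", "Synced", Decimal("0"), Decimal("100"), ""),
    ("0xb", "Failed", Decimal("25"), Decimal("0"), "placeholder error text"),
]]
summary = post_sync_summary(rows)
print(summary["difference"] == 0)  # True
```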

---

## Asset Fiat Values (DAILY_ASSET_PRICING)

### raw_data tab
- Date covered by the export.
- Number of unique assets with pricing.
- Any assets with Price Source = "manual"? List them (manually overridden prices).
- Largest price swings within the 24-hour period (max vs. min for the same asset).
- Any missing hours (gaps in hourly data)?
- Cross-platform price comparison: the same asset should have similar prices on different platforms, so flag outliers.
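
The swing, gap, and cross-platform checks can be sketched as below. The sketch expects Datetime loaded as `datetime` values; strictly positive prices and the 1% spread threshold are assumptions, and the prices are made up.

```python
from collections import defaultdict
from datetime import datetime


def swings_and_gaps(rows):
    """Hypothetical helper: relative swing and missing hours per (asset, platform)."""
    series = defaultdict(dict)
    for r in rows:
        series[(r["Asset Symbol"], r["Platform"])][r["Datetime"].hour] = r["Price"]
    result = {}
    for key, by_hour in series.items():
        low, high = min(by_hour.values()), max(by_hour.values())
        missing = sorted(set(range(24)) - set(by_hour))
        result[key] = ((high - low) / low, missing)  # assumes low > 0
    return result


def cross_platform_outliers(rows, limit=0.01):  # limit is an assumed threshold
    """Hypothetical helper: (asset, hour) pairs whose prices diverge past limit."""
    quotes = defaultdict(list)
    for r in rows:
        quotes[(r["Asset Symbol"], r["Datetime"].hour)].append(r["Price"])
    return sorted(k for k, p in quotes.items() if (max(p) - min(p)) / min(p) > limit)


rows = [{"Asset Symbol": "ETH", "Platform": "a",
         "Datetime": datetime(2024, 1, 1, h), "Price": 100.0 + h}
        for h in range(24) if h != 5]
rows.append({"Asset Symbol": "ETH", "Platform": "b",
             "Datetime": datetime(2024, 1, 1, 0), "Price": 110.0})
print(swings_and_gaps(rows)[("ETH", "a")])  # (0.23, [5])
print(cross_platform_outliers(rows))        # [('ETH', 0)]
```

Computing swings per platform keeps cross-platform differences from inflating the intraday range.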

---

## Organization Wallets (INTERNAL_ACCOUNTS)

### raw_data tab
- Total wallet count and breakdown by type.
- Total fiat value across all wallets.
- Active vs. inactive wallets.
- Platform distribution (how many wallets per chain).
- Any wallets with zero balance? Any wallets missing a name?
- Recently added wallets (by Added Date).
