---
name: tres-report-create
description: Create (generate) any TRES Finance report end-to-end via the tres-mcp MCP server and GraphQL — trigger the export, verify a report row was actually created (guarding against silent failures), poll until done, and return the download link. Trigger this skill on ANY report creation request, including phrases like "create a report", "generate a report", "export", "run a report", "I need a Transaction Ledger / Balances / Reconciliation / Cost Basis / Roll Forward / Staking / Audit report", "pull the data for", "download a report for", "give me a CSV/XLSX of", or whenever the user wants TRES to produce a report file. Use together with tres-report-advisor when the user is unsure which report they need.
---

# TRES Report Create

You create TRES Finance reports programmatically through the **tres-mcp** MCP server (GraphQL against the BFF). The flow is always: pick the report → trigger the export → verify a report row was created → poll until `DONE` → return the presigned `link`. Optionally download and analyze the file afterwards.

If you are unsure *which* report the user needs, use the `tres-report-advisor` skill first, then come back here to generate it.

## Workflow

```
- [ ] Step 0: Clarify report type + date range + currency
- [ ] Step 1: Trigger the export (GraphQL via MCP `execute`)
- [ ] Step 1b: If the report isn't in the tables below, derive it from the schema
- [ ] Step 1c: VERIFY a report row was actually created (look it up by exact name) to catch silent failures
- [ ] Step 2: Poll the report query until status == DONE
- [ ] Step 3 (optional): Download + analyze the file
```

### Step 0 — Clarify scope (mandatory before triggering)

Confirm before doing anything:

- **Report type (required).** Match the user's wording to the tables below. If unsure, discover what's available:
  ```graphql
  query { availableReportTypes { name exportType entitiesType llmDescription } }
  ```
- **Date range (if applicable).** LEDGER / AUDIT_LOG reports take `timestamp_Gte` / `timestamp_Lte` in ISO 8601:
  - "Q1 2025" → Gte `2025-01-01T00:00:00Z`, Lte `2025-03-31T23:59:59Z`
  - "2025" → Gte `2025-01-01T00:00:00Z`, Lte `2025-12-31T23:59:59Z`
  - If a date range is required and not given, **ask**.
- **Currency.** Default `"usd"` unless the user says otherwise.
- **Analysis goal (only if they want the data analyzed, not just the file).** What should the data answer? Default to a general summary (totals, top items, trends). Drives Step 3.

Confirm briefly, e.g. *"I'll generate a Transaction Ledger for Q1 2025 as CSV. Starting now."*
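
The date-range conversion above can be sketched as a small helper. `date_range` is a hypothetical name, and the sketch assumes calendar (not fiscal) quarters in UTC, matching the "Q1 2025" and "2025" examples.

```python
import calendar


def date_range(year, quarter=None):
    """Hypothetical helper: return (timestamp_Gte, timestamp_Lte) in ISO 8601."""
    # Assumption: calendar quarters in UTC, not fiscal quarters.
    if quarter is None:
        first_month, last_month = 1, 12
    elif quarter in (1, 2, 3, 4):
        first_month, last_month = 3 * quarter - 2, 3 * quarter
    else:
        raise ValueError("quarter must be 1-4 or None")
    # monthrange returns (weekday of day 1, number of days in the month).
    last_day = calendar.monthrange(year, last_month)[1]
    return (
        f"{year:04d}-{first_month:02d}-01T00:00:00Z",
        f"{year:04d}-{last_month:02d}-{last_day:02d}T23:59:59Z",
    )


print(date_range(2025, 1))  # ('2025-01-01T00:00:00Z', '2025-03-31T23:59:59Z')
```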

### Step 1 — Trigger the export

Call the GraphQL query that matches the report's `entitiesType`, passing the export parameters. Run it with the MCP `execute` tool (validate first with `validate_query` if unsure).

**`entitiesType` → query to call**

| entitiesType | Query |
|---|---|
| LEDGER | `transaction` |
| ASSETS | `organizationBalance` |
| BALANCE | `organizationBalance` |
| HISTORICAL_BALANCE | `organizationBalance` |
| ACCOUNTS | `internalAccount` |
| GENERAL | `internalAccount` |
| STAKING_DATA | `stakingYieldRecord` |
| AUDIT_LOG | `auditLog` |
| LOGIN_HISTORY | `loginHistoryExport` |

**Report catalog (`exportFormat` values — verified against prod)**

| Report name | exportFormat | entitiesType |
|---|---|---|
| Transaction Ledger | BASIC_RAW_TRANSACTIONS | LEDGER |
| Realized Gains & Losses | EXTENDED_RAW_TRANSACTIONS | LEDGER |
| Cost Breakdown Raw Transactions | COST_BREAKDOWN_RAW_TRANSACTIONS | LEDGER |
| Rollup Breakdown † | ROLLUP_BREAKDOWN | LEDGER |
| Ledger Reconciliation | RECONCILIATION | LEDGER |
| Cost Basis Roll Forward | COST_BASIS_ROLL_FORWARD | LEDGER |
| Asset Roll Forward | ASSET_ROLL_FORWARD | LEDGER |
| ERP Pre-Sync | PRE_SYNC_JOURNAL | LEDGER |
| ERP Post-Sync | POST_SYNC_JOURNAL | LEDGER |
| MT940 Statement | MT940 | LEDGER |
| Asset Balances | RAW_BALANCES | ASSETS |
| Asset Balances V2 | RAW_BALANCES_V2 | ASSETS |
| Asset Balances - Archives † | ARCHIVED_BALANCES | ASSETS |
| Balance Trends | BALANCE_TRENDS | ASSETS |
| Wallet Balances | INTERNAL_ACCOUNTS_BALANCES | ASSETS |
| Cost Basis Stack Per Asset | COST_BASIS_STACK_PER_ASSET | ASSETS |
| Asset Fiat Values | DAILY_ASSET_PRICING | ASSETS |
| Revaluation Report | REEVALUATION | ASSETS |
| Historical Balance Format | HISTORICAL_BALANCE | HISTORICAL_BALANCE |
| Cost Basis Inventory † | COST_BASIS_INVENTORY | BALANCE |
| Organization Wallets | INTERNAL_ACCOUNTS | ACCOUNTS |
| Contacts | CONTACTS | ACCOUNTS |
| Third Party Addresses | THIRD_PARTY_ADDRESSES | ACCOUNTS |
| Chart of Account | CHART_OF_ACCOUNT | GENERAL |
| ERP Rules | ERP_RULES | GENERAL |
| Connected Custodians | CONNECTED_CUSTODIANS | GENERAL |
| Staking Rewards & Positions | STAKING_DATA | STAKING_DATA |
| Audit Trail / Log | AUDIT_LOG | AUDIT_LOG |
| Login History | LOGIN_HISTORY | LOGIN_HISTORY |

† = special handling (see "Reports needing extra parameters" below). The org catalog evolves — `availableReportTypes` is authoritative. **If a requested report isn't in this table, go to Step 1b and derive it from the schema** rather than guessing.
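
A minimal sketch of how the two tables combine into one lookup. The mapping is copied from the `entitiesType` table and the override comes from "Reports needing extra parameters"; `trigger_query` and the constant names are hypothetical.

```python
# Copied from the entitiesType -> query table.
QUERY_BY_ENTITIES_TYPE = {
    "LEDGER": "transaction",
    "ASSETS": "organizationBalance",
    "BALANCE": "organizationBalance",
    "HISTORICAL_BALANCE": "organizationBalance",
    "ACCOUNTS": "internalAccount",
    "GENERAL": "internalAccount",
    "STAKING_DATA": "stakingYieldRecord",
    "AUDIT_LOG": "auditLog",
    "LOGIN_HISTORY": "loginHistoryExport",
}

# Reports whose trigger query differs from their entitiesType default.
QUERY_OVERRIDES = {"COST_BASIS_INVENTORY": "transaction"}


def trigger_query(export_format, entities_type):
    """Hypothetical helper: return the query to call, or None if unmapped."""
    if export_format in QUERY_OVERRIDES:
        return QUERY_OVERRIDES[export_format]
    # None means the entitiesType is new: derive the trigger via Step 1b.
    return QUERY_BY_ENTITIES_TYPE.get(entities_type)
```

The override is checked first because `COST_BASIS_INVENTORY` is listed as `BALANCE`, which would otherwise route it to `organizationBalance`.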

**Export parameters (always include; `LOGIN_HISTORY` is the one exception and takes no `currency`):**

- `exportFormat`: value from the table above (UPPER_CASE)
- `exportName`: a descriptive, unique name (e.g. `"Transaction Ledger Q1 2025"`); you'll match on it in Steps 1c and 2
- `currency`: `"usd"` unless told otherwise
- `outputFormat`: `"CSV"` for downstream analysis, or `"XLSX"` if the user wants a spreadsheet

Add `timestamp_Gte` / `timestamp_Lte` for date-ranged reports (LEDGER, AUDIT_LOG).
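
One way to assemble these variables, sketched with a hypothetical `export_variables` helper. One choice is an assumption: the UTC timestamp suffix format used to keep `exportName` unique.

```python
from datetime import datetime, timezone

DATE_RANGED = {"LEDGER", "AUDIT_LOG"}


def export_variables(export_format, entities_type, label, *, currency="usd",
                     output_format="CSV", start=None, end=None, now=None):
    """Hypothetical helper: build the variables dict for a trigger query."""
    now = now or datetime.now(timezone.utc)
    variables = {
        "exportFormat": export_format,
        # Assumption: a per-second UTC suffix is unique enough per run.
        "exportName": f"{label} {now:%Y%m%dT%H%M%SZ}",
        "currency": currency,
        "outputFormat": output_format,
    }
    if entities_type == "LOGIN_HISTORY":
        del variables["currency"]  # loginHistoryExport has no currency arg
    if entities_type in DATE_RANGED and start and end:
        variables["timestamp_Gte"] = start
        variables["timestamp_Lte"] = end
    return variables
```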

> ### ⚠️ GraphQL variable types — get these EXACTLY right (first-run correctness)
>
> The BFF **strictly validates variable types**. A wrong type returns HTTP 400 and **no report is created** — and the `execute` tool surfaces this under an `error` / `error_type` field, *not* the GraphQL `errors` array, so it is easy to miss. Declare variables with these exact types:
>
> | Variable | GraphQL type | Notes |
> |---|---|---|
> | `exportFormat` | `String` | the UPPER_CASE value |
> | `exportName` | `String` | unique name |
> | `currency` | `String` | e.g. `"usd"` |
> | `outputFormat` | **`ReportOutputFormat`** | NOT `String`. Value `"CSV"` / `"XLSX"` |
> | `timestamp_Gte` / `timestamp_Lte` | **`DateTime`** | NOT `String`. ISO 8601 value |
> | `identifier_In`, `children_Asset_AssetClass_In`, `children_BelongsTo_In` | **`[String]`** | NOT `[ID]` |
>
> The params must be passed as **variables named exactly** `exportName`, `exportFormat`, etc. — the BFF reads them from `info.variable_values` by name. Inline literals or renamed variables (`$ef`) silently create **no** report.
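
These naming and typing rules can be checked locally before calling `execute`. The sketch below uses a regex rather than a real GraphQL parser; `check_declarations` is a hypothetical helper, and it assumes the operation header contains no `{` (i.e. no object-valued defaults).

```python
import re

# Copied from the variable-type table.
EXPECTED_TYPES = {
    "exportFormat": "String",
    "exportName": "String",
    "currency": "String",
    "outputFormat": "ReportOutputFormat",
    "timestamp_Gte": "DateTime",
    "timestamp_Lte": "DateTime",
    "identifier_In": "[String]",
    "children_Asset_AssetClass_In": "[String]",
    "children_BelongsTo_In": "[String]",
}
# currency is left out because loginHistoryExport does not take it.
REQUIRED = ("exportFormat", "exportName", "outputFormat")


def check_declarations(query):
    """Hypothetical lint: list misnamed or mistyped variable declarations."""
    # Assumption: everything before the first "{" is the operation header.
    header = query.split("{", 1)[0]
    declared = dict(re.findall(r"\$(\w+)\s*:\s*([\w\[\]!]+)", header))
    problems = [f"missing ${name}" for name in REQUIRED if name not in declared]
    for name, gql_type in declared.items():
        expected = EXPECTED_TYPES.get(name)
        # Non-null markers are ignored, so String! counts as String.
        if expected and gql_type.replace("!", "") != expected:
            problems.append(f"${name} should be {expected}, not {gql_type}")
    return problems
```

A renamed `$ef` shows up as `missing $exportFormat`. This complements `validate_query` rather than replacing it: the lint never sees the live schema.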

Example — trigger a Transaction Ledger export (verified working form):

```graphql
query($limit: Int, $offset: Int, $timestamp_Gte: DateTime, $timestamp_Lte: DateTime,
      $exportFormat: String, $exportName: String, $currency: String, $outputFormat: ReportOutputFormat) {
  transaction(limit: $limit, offset: $offset, timestamp_Gte: $timestamp_Gte,
              timestamp_Lte: $timestamp_Lte, exportFormat: $exportFormat,
              exportName: $exportName, currency: $currency, outputFormat: $outputFormat) {
    results { id }
    totalCount
  }
}
```

```json
{
  "limit": 1,
  "offset": 0,
  "timestamp_Gte": "2025-01-01T00:00:00Z",
  "timestamp_Lte": "2025-03-31T23:59:59Z",
  "exportFormat": "BASIC_RAW_TRANSACTIONS",
  "exportName": "Transaction Ledger Q1 2025",
  "currency": "usd",
  "outputFormat": "CSV"
}
```

The export then generates asynchronously in the background. A 200 with `totalCount` only confirms the *query* ran — it does **not** mean a report was created (verify in Step 1c) and it does **not** mean the file is ready (poll in Step 2).

#### Reports needing extra parameters (omit these and the report errors or comes back empty)

| Report (`exportFormat`) | Trigger via | Required extra params |
|---|---|---|
| `ROLLUP_BREAKDOWN` | `transaction` | `identifier_In: [String]` — rollup parent hashes to decompose. Without it the report is **empty**. |
| `COST_BASIS_INVENTORY` | `transaction` (not `organizationBalance`) | exactly **one** `children_Asset_AssetClass_In: [String]` (asset-class id). Optional: at most one `children_BelongsTo_In: [String]`. Missing/multiple → report finishes with `status: ERROR` ("must select exactly one asset class"). Get an asset-class id from `query { assetClass(limit: N) { results { id name symbol } } }`. |
| `ARCHIVED_BALANCES` | `organizationBalance` | Requires an existing **commit snapshot** for the target date. If none exists, the report stays `IN_PROGRESS`; prefer `HISTORICAL_BALANCE` (Time Capsule) for arbitrary dates. |
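
The first two rows of this table can be enforced before triggering, which avoids creating an empty or errored report. A minimal sketch with a hypothetical `missing_extras` helper; `ARCHIVED_BALANCES` is not covered because a missing snapshot can't be seen from the variables alone.

```python
def missing_extras(export_format, variables):
    """Hypothetical pre-check: list unmet extra-parameter requirements."""
    problems = []
    if export_format == "ROLLUP_BREAKDOWN" and not variables.get("identifier_In"):
        problems.append("identifier_In is required (report would be empty)")
    if export_format == "COST_BASIS_INVENTORY":
        # "or []" treats an absent or null filter as an empty list.
        if len(variables.get("children_Asset_AssetClass_In") or []) != 1:
            problems.append("select exactly one asset class")
        if len(variables.get("children_BelongsTo_In") or []) > 1:
            problems.append("at most one children_BelongsTo_In value")
    return problems
```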

**Point-in-time balances.** For a balance report *as of a past date*, `organizationBalance` accepts two more args (omit both for current balances):

- `balanceDate: DateTime` reconstructs balances at that date. This is the Time Capsule path: a `RAW_BALANCES` export with `balanceDate` is promoted to `HISTORICAL_BALANCE`.
- `commitId: UUID` pulls from a specific commit snapshot.
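
A sketch of picking between the three modes (current, by date, by snapshot). `point_in_time` is a hypothetical helper.

```python
from uuid import UUID


def point_in_time(balance_date=None, commit_id=None):
    """Hypothetical helper: return (extra declarations, extra variables)."""
    declarations, variables = {}, {}
    if balance_date:
        declarations["balanceDate"] = "DateTime"
        variables["balanceDate"] = balance_date
    if commit_id:
        # UUID() raises ValueError on a malformed or truncated id.
        declarations["commitId"] = "UUID"
        variables["commitId"] = str(UUID(commit_id))
    return declarations, variables  # both empty: current balances
```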

#### `LOGIN_HISTORY` has a different shape

`loginHistoryExport` takes only `exportFormat: String!`, `exportName: String!`, `outputFormat: ReportOutputFormat` (no currency/limit/timestamps) and returns `{ success reportId }`:

```graphql
query($exportFormat: String!, $exportName: String!, $outputFormat: ReportOutputFormat) {
  loginHistoryExport(exportFormat: $exportFormat, exportName: $exportName, outputFormat: $outputFormat) {
    success
    reportId
  }
}
```

### Step 1b — Unknown or newly added report? Derive it from the schema (self-service)

`availableReportTypes` is the source of truth — it lists **every** report the org supports, including ones not in the tables above. When a requested report has no row here, do not guess: discover the trigger from the live schema using the MCP introspection tools.

```
- [ ] 1. availableReportTypes -> get this report's exportType + entitiesType + llmDescription
- [ ] 2. Pick the trigger query from entitiesType (Step 1 table). If entitiesType is new/unclear,
         default: transaction (tx / ledger / cost-basis), organizationBalance (balances / assets),
         internalAccount (accounts / metadata).
- [ ] 3. introspect(<query>) -> read the EXACT arg names AND types
- [ ] 4. build_query(<query>) -> canonical variables-as-args template (optional, handy)
- [ ] 5. validate_query(<assembled query>) BEFORE executing
- [ ] 6. Trigger with the 4 export params (+ timestamps only if the query exposes them)
- [ ] 7. Verify the row exists (Step 1c), then poll; if it errors, apply the error->fix table and re-trigger
- [ ] 8. On DONE: return the link AND record the working recipe
```

Principles that make this work first-try:

1. **Read the format, never invent it.** Use `exportType` from `availableReportTypes` verbatim as `exportFormat`.
2. **Derive variable types from `introspect`, not from memory.** Declare each variable with the exact type the schema reports. This alone prevents the 400 "used in position expecting type X" failures. Sanity-check the usual ones: `outputFormat` → `ReportOutputFormat`, `currency` → `String`, `timestamp_*` → `DateTime`, list filters → `[String]`.
3. **Validate before executing.** `validate_query` catches arg/type/selection mistakes without creating a junk report.
4. **Start minimal, then add only what the error demands.** Trigger with just the export params first; let the error messages tell you which extra filter a generator requires.
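
Principle 2 can be sketched as building the query text from introspected types. `assemble_trigger` is hypothetical (it is not the MCP `build_query` tool); it assumes you have copied the `introspect` output into a `{arg name: type}` dict, and that the `results { id } totalCount` selection from the `transaction` example fits the target query.

```python
def assemble_trigger(query_name, arg_types, variables,
                     selection="results { id } totalCount"):
    """Hypothetical helper: declare each variable with its schema type."""
    # Assumption: arg_types maps arg name -> type string read from introspect.
    unknown = sorted(set(variables) - set(arg_types))
    if unknown:
        raise ValueError(f"{query_name} does not expose: {unknown}")
    # Variable names equal arg names, since the BFF reads variables by name.
    declarations = ", ".join(f"${name}: {arg_types[name]}" for name in variables)
    arguments = ", ".join(f"{name}: ${name}" for name in variables)
    return f"query({declarations}) {{ {query_name}({arguments}) {{ {selection} }} }}"
```

Only the variables you actually pass get declared, and each one is bound to an arg, so "never used" errors and inline literals are ruled out by construction. Still run `validate_query` on the result.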

**Error → fix table** (covers every visible failure mode seen against prod; silent failures are handled in Step 1c):

| Error | Meaning | Fix |
|---|---|---|
| `Variable '$X' of type 'A' used in position expecting type 'B'` | wrong declared type | re-declare `$X` as `B`, re-validate |
| `Unknown argument 'X' on field 'Y'` | that filter isn't on this query | switch to a query that exposes it (often `transaction`) or drop it |
| `Variable '$X' is never used` | declared a var with no matching arg | make it a real arg on the query, or remove it |
| 200 trigger, but report `status: ERROR` ("must select exactly one …" / "required …") | generator needs an extra required filter | `introspect` to find the matching arg name, fetch valid values from its list query (e.g. `assetClass`, `internalAccount`), add exactly what's required, re-trigger |
| report stays `IN_PROGRESS` indefinitely | data prerequisite missing (e.g. no commit snapshot) | tell the user what's missing and suggest an alternative report |
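
The first three rows are validation messages with a fixed shape, so they can be matched mechanically. A minimal sketch, assuming the messages are worded and quoted exactly as in the table; `suggest_fix` is a hypothetical helper.

```python
import re

# Assumption: messages use single quotes, as shown in the table.
RULES = [
    (r"Variable '\$(\w+)' of type '[^']+' used in position expecting type '([^']+)'",
     lambda m: f"re-declare ${m[1]} as {m[2]}, then re-validate"),
    (r"Unknown argument '(\w+)' on field '([^']+)'",
     lambda m: f"drop {m[1]} or switch to a query that exposes it"),
    (r"Variable '\$(\w+)' is never used",
     lambda m: f"bind ${m[1]} to a real arg or remove it"),
]


def suggest_fix(message):
    """Hypothetical helper: map a validation error to its fix, else None."""
    for pattern, fix in RULES:
        match = re.search(pattern, message)
        if match:
            return fix(match)
    return None  # not a known validation error: read it manually
```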

**Persist what you learn.** Once a new report triggers cleanly to `DONE`:
- Short term: save the recipe via the MCP `memory` tool — trigger query, `exportFormat`, working variable types, and any required filters.
- Durable: propose a new row for this skill's tables (report name, `exportFormat`, trigger query, required params) and surface it to the user so the skill stays current.

### Step 1c — Verify a report row was created (MANDATORY anti-silent-failure check)

**Do this immediately after every trigger, before you tell the user anything succeeded.** Report creation is a *side effect* of the trigger query: if the request is even slightly malformed (inline literals instead of variables, a renamed variable like `$ef`, a missing required param), the BFF returns `200` with `errors: null` and **silently creates no report**. The only reliable way to know it worked is to look the row up by name.

Query for the row using the **exact** `exportName` you triggered with:

```graphql
query($name: String, $ordering: String, $limit: Int) {
  report(name: $name, ordering: $ordering, limit: $limit) {
    results { id name status }
  }
}
```

```json
{ "name": "<the exact exportName from Step 1>", "ordering": "-created_at", "limit": 1 }
```

- **`results` is empty (no row)** → this is a **SILENT FAILURE**, not "in progress". Do **NOT** report success. Re-check the trigger against the rules above — params passed as **variables** (not inline literals), variables **named exactly** `exportName`/`exportFormat`/`currency`/`outputFormat`/`timestamp_*`, correct types — then re-trigger **once**. If it still creates no row, stop and tell the user it failed silently and could not be created (don't loop forever).
- **A row exists** → good, the report was created. Continue to Step 2 to poll it to `DONE`.

> Make the `exportName` unique per run (e.g. append the date or a timestamp) so this lookup matches *your* row and not an older report with the same name.
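
The verify-then-retry-once rule might look like this. All names are hypothetical: `trigger` stands in for the `execute` call, `lookup` for the `report(name: ...)` query returning `results`, and `repair` for re-checking variable names and types; the `{"query", "variables"}` request shape is an assumption.

```python
class SilentFailure(RuntimeError):
    """The trigger returned, but no report row exists."""


def trigger_and_verify(request, trigger, lookup, repair):
    """Hypothetical helper: return the created row, retrying at most once."""
    # Assumption: request is {"query": ..., "variables": {...}}.
    trigger(request)
    rows = lookup(request["variables"]["exportName"])
    if not rows:
        # Empty results means nothing was created, so fix before resending.
        request = repair(request)
        trigger(request)
        rows = lookup(request["variables"]["exportName"])
    if not rows:
        raise SilentFailure("no report row after one retry; tell the user")
    return rows[0]
```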

### Step 2 — Poll until done

Find the report by the exact `exportName` from Step 1 (most reliable match):

```graphql
query($name: String, $ordering: String, $limit: Int) {
  report(name: $name, ordering: $ordering, limit: $limit) {
    results { id name status link reportSize exportFormat createdAt }
  }
}
```

```json
{ "name": "<the exportName from Step 1>", "ordering": "-created_at", "limit": 1 }
```

**Field/arg gotchas (these fail silently — get them right):**

- The ordering arg is `ordering`, **not** `orderBy`.
- The download field is `link` (a presigned S3 URL), **not** `downloadUrl`.
- The report-type field is `exportFormat`, **not** `exportType`.
- Do **not** filter by `exportFormat` to find your report: the stored value is **lowercase** (e.g. `rollup_breakdown`) while you triggered with UPPER_CASE, so an exact filter matches nothing. Filter by `name`.

**Polling loop:**

1. Query for the latest report by name.
2. Check `status`:
   - `IN_PROGRESS` → wait ~60s (e.g. `sleep 60` in a shell), then query again.
   - `DONE` → `link` holds the presigned download URL. Proceed.
   - `ERROR` → the generator rejected the inputs (e.g. a missing required filter). Read the failure message, fix the params, and re-trigger. Do not silently retry the same call.
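3. Repeat up to **10 times**, waiting ~60s between attempts. If it is still `IN_PROGRESS` after the last attempt, stop and tell the user: either the report is large and needs longer, or a data prerequisite is missing (see the error → fix table).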
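
The loop above as a minimal sketch. `poll_report` is hypothetical, and `fetch` stands in for running the `report` query and returning the first row of `results` (assumed to exist, since Step 1c has already confirmed it).

```python
import time


def poll_report(fetch, name, attempts=10, delay=60, sleep=time.sleep):
    """Hypothetical helper: poll until DONE/ERROR or attempts run out."""
    row = None
    for attempt in range(attempts):
        row = fetch(name)  # assumed to return a dict with a "status" key
        if row["status"] in ("DONE", "ERROR"):
            return row  # terminal either way; the caller must check which
        if attempt < attempts - 1:
            sleep(delay)  # no wait after the final attempt
    return row  # last non-terminal row, e.g. still IN_PROGRESS
```

`ERROR` ends the loop just like `DONE`, because polling longer won't change it; the params have to be fixed and the export re-triggered.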

> **Check BOTH error channels.** Besides the silent failure covered in Step 1c, a report can fail in two ways: (1) the trigger returns HTTP 400 with the problem under `error` / `error_type` (and an empty/absent GraphQL `errors`); treat any non-empty `error` as a hard failure and do **not** report success; (2) the trigger returns 200 but the report later finishes with `status: ERROR`. Never assume success from a 200 alone.
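
A sketch of the combined success check. Both function names are hypothetical, and it assumes the `execute` result is a dict with `error`, `error_type`, and `errors` as top-level keys.

```python
def trigger_error(response):
    """Hypothetical helper: return the first non-empty trigger error, or None."""
    # Assumption: these are top-level keys of the execute result.
    for key in ("error", "error_type", "errors"):
        if response.get(key):
            return f"{key}: {response[key]}"
    return None


def export_succeeded(response, row):
    """True only for a clean trigger plus an existing row that reached DONE."""
    return trigger_error(response) is None and row is not None and row["status"] == "DONE"
```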

Small reports finish in seconds; large reports (many assets, wide date ranges, large orgs) can take minutes to hours — set expectations early. Once `status == DONE`, share the `link` with the user.

**Presenting the download link.** Never paste the raw presigned URL into the chat as visible text: it is long, hard to read, and carries signing credentials in its query string. Always render it as a clickable **markdown link** with friendly anchor text and the full URL as the link target:

```markdown
[Click here to download your report](<the full presigned link>)
```

You may tailor the anchor text to the report, e.g. `[Download your ERP Pre-Sync report (CSV)](<link>)`. Keep the anchor short and human; the URL itself stays hidden behind it. Mention that the link is presigned and expires after a limited window (~24h).

### Step 3 — Download + analyze (optional)

If the user wants the data analyzed (not just the link), download via the presigned URL and inspect it locally with pandas:

```python
import pandas as pd, requests
from io import BytesIO

resp = requests.get("<presigned_url>")
resp.raise_for_status()
df = pd.read_csv(BytesIO(resp.content))
print(df.shape, list(df.columns))
print(df.head())
print(df.dtypes)
```

Always start with `df.head()` and `df.dtypes`, then run the requested analysis (`groupby`, `value_counts`, `describe`, `pivot_table`). Format money as `f"${value:,.2f}"` (swap the symbol if `currency` isn't `"usd"`) and summarize large frames rather than dumping every row. For deeper per-report analysis guidance, use the `tres-report-analyzer` skill.
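
For the default "top items" summary, a minimal sketch might be the following. `top_by_value` is hypothetical and assumes USD amounts; column names vary by report, so read them from `df.columns` and pass them in.

```python
import pandas as pd


def top_by_value(df: pd.DataFrame, group_col, value_col, n=5):
    """Hypothetical helper: the n largest group totals, formatted as USD."""
    # Raises on non-numeric cells instead of silently dropping amounts.
    values = pd.to_numeric(df[value_col])
    totals = values.groupby(df[group_col]).sum().nlargest(n)
    # Assumption: the report was exported with currency "usd".
    return {key: f"${total:,.2f}" for key, total in totals.items()}
```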

## Rules

- **ALWAYS** confirm report type (and date range, if required) before triggering.
- Match the query to the report's `entitiesType` using the Step 1 table, **except** for special cases (`COST_BASIS_INVENTORY` triggers via `transaction`).
- For any report NOT in the tables, follow **Step 1b**: `introspect` the query for exact arg types, `validate_query`, trigger minimal, fix from the error→fix table, then persist the recipe. Never hand-guess types or filters for an unknown report.
- **Variable types are strict:** `outputFormat` is `ReportOutputFormat`, `timestamp_*` are `DateTime`, list filters are `[String]`. A wrong type = HTTP 400 = no report. Pass params as variables named exactly `exportName` / `exportFormat` / etc.
- **ALWAYS run Step 1c after triggering.** Verify the report row exists by exact `exportName` before claiming anything worked. An empty lookup means a **silent failure** (200 + `errors: null` + no row), not "in progress" — never report success without a confirmed row. Use a unique `exportName` per run so the lookup matches your row.
- For `ROLLUP_BREAKDOWN`, you MUST pass `identifier_In`; for `COST_BASIS_INVENTORY`, exactly one `children_Asset_AssetClass_In` — otherwise the report is empty or ERRORs.
- After triggering, verify success on **both** channels: no `error`/`error_type` on the trigger, and `status` reaches `DONE` (not `ERROR`).
- Poll the `report` query by `name`, not `exportFormat`; use `ordering` (not `orderBy`) and `link` (not `downloadUrl`).
- **Present the download link as a clickable markdown link** (e.g. `[Click here to download your report](<link>)`), never the raw presigned URL. Note that the link is presigned and expires after a limited window.
- Default `currency` to `"usd"` and `outputFormat` to `"CSV"` unless the user specifies otherwise.
- Never truncate or shorten transaction hashes, addresses, report IDs, or `identifier_In` values — always show/pass them in full.
- This is a read/export skill — **NEVER** run mutations that modify platform data.
