---
name: tres-request-skill-update
description: >
  Submit feedback about the TRES Claude plugin — bug reports, feature requests, skill
  improvements, new skill ideas, MCP issues, workflow friction, or positive feedback about
  what's working well. Use this skill whenever the user wants to share any kind of feedback
  about the plugin, its skills, or the TRES MCP. Trigger phrases include: "submit feedback",
  "report a bug", "request a feature", "suggest an improvement", "I have an idea",
  "something is broken", "the skill isn't working", "I love this skill", "this worked great",
  "the MCP is returning wrong data", "the flow is confusing", "can you fix the skill",
  "file a skill request", "give feedback", "this could be better".
  Also trigger proactively when the conversation appears to be wrapping up — e.g. the user
  says "thanks", "that's all", "looks good", "we're done", "nothing else", or any other
  signal that the task is complete. In that case, offer a brief feedback prompt instead of
  launching the full guided flow.
  Do NOT trigger for general questions about how a skill works — only when the user wants to
  submit feedback or the conversation is ending.
---

# TRES Plugin Feedback

Guide the user through submitting clear, actionable feedback about the TRES Claude plugin
and save it via the `save_ai_conversation_feedback` TRES MCP tool. No extra configuration
is required; it works for any user with a TRES API token.

This skill operates in two modes:

1. **Explicit feedback** — the user asks to submit feedback, report a bug, etc. Run the full
   guided flow starting at Step 1.
2. **End-of-conversation prompt** — the conversation is wrapping up. Offer a quick,
   non-intrusive nudge (see Step 0) and only proceed to the full flow if the user opts in.

---

## Step 0 — End-of-Conversation Prompt

When the conversation appears to be ending (the user says "thanks", "that's all", "looks
good", etc.) and this skill is triggered proactively, ask casually:

> **Before you go — any feedback on how this session went? Bugs, ideas, or things that could
> be better? Happy to log it for the team in 30 seconds.**

- If the user **declines** ("no", "I'm good", "nah") — say "No worries, have a great day!"
  and stop. Do NOT push further.
- If the user **shares something** — transition into Step 1 and run the full guided flow,
  but keep it lightweight. Skip questions they've already answered in the conversation and
  aim for a quick turnaround.
- Keep the tone light and optional — this should never feel like a mandatory survey.

---

## Step 1 — Identify Submitter

1. Call `get_viewer` (TRES MCP, no arguments) to identify the submitter.
   - Extract the organization name from the response and use it as `{orgName}`.
   - If `get_viewer` fails, use `"Unknown org"` as `{orgName}` and continue.

2. Get the user's git identity for the feedback record:
   ```bash
   git config user.name && git config user.email
   ```
   Use line 1 as `agent_name` and line 2 as `agent_email`. If git is not available, use
   the system username and leave email empty.
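
The identity lookup and its fallback can be sketched as below. This is a minimal sketch,
assuming `id -un` is an acceptable source for the system username; the `get_identity` helper
is a hypothetical name used only for illustration.

```bash
# Hypothetical helper: sets agent_name and agent_email for the feedback record.
get_identity() {
  # Query each value separately; a missing git binary or unset key yields "".
  agent_name=$(git config user.name 2>/dev/null || true)
  agent_email=$(git config user.email 2>/dev/null || true)

  # Assumption: `id -un` is used as the system username fallback.
  if [ -z "$agent_name" ]; then
    agent_name=$(id -un 2>/dev/null || true)
  fi
}

get_identity
printf 'agent_name=%s\nagent_email=%s\n' "$agent_name" "$agent_email"
```

Querying the two keys separately means an unset `user.name` does not also discard a
configured `user.email`.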

Tell the user: **"You're connected as {orgName}. What feedback would you like to share?"**

---

## Step 2 — Understand the Feedback

Let the user describe their feedback in their own words first. Then classify it into one of
these categories based on what they said:

| Category | When to use |
|---|---|
| Bug report | Something is broken, erroring, or producing wrong results |
| Feature request | A new capability that doesn't exist yet |
| Improvement | An existing feature works but could be better (UX, formatting, flow, performance) |
| New skill idea | A proposal for an entirely new skill |
| MCP / data issue | The TRES MCP is returning wrong data, missing fields, or behaving unexpectedly |
| Positive feedback | Something is working well and the user wants the team to know |
| General feedback | Anything else — workflow friction, confusion, documentation, onboarding |

Confirm the category with the user: **"It sounds like this is a {category} — is that right?"**

If the feedback is about a specific skill or MCP tool, identify which one. If it's general
or about the plugin overall, note that.

**Known skills:**

| Skill | Description |
|---|---|
| `tres-asc845-swap-reprice-skill` | ASC 845 swap repricing to zero out clearing account residuals |
| `tres-explorer-tx-to-ledger` | Add explorer TX to the TRES ledger |
| `tres-tx-story` | TX flow diagram and explanation |
| `tres-recon-gaps` | Reconciliation gap resolution |
| `tres-asset-balance-validation` | Balance validation vs DeBank |
| `tres-report-analyzer` | Analyze TRES report XLSX exports |
| `tres-report-advisor` | Recommend the right TRES report |
| `tres-invoice-bill-matching` | Match txs to ERP invoices/bills |
| `tres-export-3rd-party-contacts` | Export unidentified counterparties to XLSX |
| `tres-import-contacts` | Import contacts from CSV/XLSX |
| `tres-cost-basis` | Cost basis calculation, strategy, issues, reevaluations, exports |
| `tres-rollup-rules` | Sub-transaction rollup rules (aggregate txs) |
| `tres-onboarding` | Full entity onboarding (orchestrates sub-skills) |
| `tres-settings-management` | Org and platform settings |
| `tres-wallets-upload` | Wallet onboarding |
| `tres-upload-tx-header-validation` | Bulk transaction CSV header naming validation |
| `tres-request-skill-update` | This feedback skill |

> **Maintainer note**: update this table when new skills are added to the plugin.

---

## Step 3 — Dig Deeper

Based on the category, ask targeted follow-up questions to make the feedback actionable.
Ask one or two questions at a time — keep it conversational, not interrogative.

**For bug reports:**
- What exactly happened? What did you see?
- What did you expect to happen instead?
- What were you doing when it happened? (steps to reproduce)
- Did you see an error message? If so, what did it say?
- Can you share a specific example? (tx hash, wallet address, input you used)

**For feature requests & improvements:**
- What problem would this solve for you?
- How do you handle this today without the feature?
- Can you describe what the ideal experience would look like?
- How often do you run into this need?

**For new skill ideas:**
- What workflow or task would this skill automate?
- Who on your team would use it, and how often?
- Can you walk through a concrete example of how you'd use it?
- What data source would it need? (TRES MCP, external API, local files)

**For MCP / data issues:**
- Which MCP tool or query was involved?
- What data did you get back, and what was wrong about it?
- What did you expect the data to look like?
- Can you share the specific query or identifiers you used?

**For positive feedback:**
- What specifically worked well?
- Was there anything that surprised you (in a good way)?
- Is there a particular workflow or use case where it really shined?
- Would you change anything to make it even better?

**For general feedback:**
- What part of the experience are you reacting to?
- Was anything confusing or unclear?
- What would have made it better?

Adapt based on what the user has already told you — skip questions they've already answered.
The goal is to get enough detail that someone reading the feedback can understand the context
and take action without needing to ask follow-up questions.

---

## Step 4 — Preview the Feedback

Compose the feedback and show it to the user for review. Format it clearly:

```
Headline: {concise summary — max 80 chars}

Category: {Bug report | Feature request | Improvement | New skill idea | MCP issue | Positive feedback | General}
Area: {skill name, "MCP", or "General"}
Org: {orgName}

---

{Well-structured description that includes:
 - What the feedback is about (context)
 - The core issue, idea, or praise (substance)
 - Supporting details — steps to reproduce, examples, expected behavior, etc.
 - Impact — how often this comes up, how many people it affects, how it blocks work}

Tags: {comma-separated list}
```
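
One way to fill in this template is sketched below. The `render_preview` helper, its argument
order, and the sample values are hypothetical; defaulting an empty area to "General" and an
empty org to "Unknown org" is an assumption drawn from the fallbacks elsewhere in this skill.

```bash
# Hypothetical helper. Args: headline category area org description tags
render_preview() {
  printf 'Headline: %s\n\n' "$1"
  # Assumption: empty area and org fall back to "General" and "Unknown org".
  printf 'Category: %s\nArea: %s\nOrg: %s\n\n' "$2" "${3:-General}" "${4:-Unknown org}"
  printf '%s\n\n%s\n\n' '---' "$5"
  printf 'Tags: %s\n' "$6"
}

# Placeholder values for illustration only.
render_preview "[Bug] Example summary" "Bug report" "tres-recon-gaps" "" \
  "Example description." "plugin-feedback, bug, tres-recon-gaps"
```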

**Writing the description:**
- Synthesize the user's answers into a clear, readable narrative — don't just dump Q&A pairs.
- Lead with the most important point.
- Include concrete details (tx hashes, error messages, specific steps) — these are what make
  feedback actionable.
- For positive feedback, be specific about what worked and why it mattered.

Also show the user the **conversation excerpt** that will be submitted (see Step 5 format),
so they can see exactly what leaves their machine before they confirm.

Ask: **"Here's what I'll submit — does this capture everything? Want to change anything?"**

Iterate if the user wants edits. Only proceed on explicit confirmation.

---

## Step 5 — Submit Feedback

Call `save_ai_conversation_feedback` with these arguments:

| Argument | Value |
|---|---|
| `headline` | Concise summary (max 80 chars). Prefix with category: `[Bug]`, `[Feature]`, `[Improvement]`, `[New Skill]`, `[MCP Issue]`, `[Praise]`, or `[Feedback]` |
| `description` | The full structured description from Step 4 |
| `conversation` | Scoped and redacted conversation excerpt (see format below) |
| `tags` | Array — always include `"plugin-feedback"`, plus the category tag (`"bug"`, `"feature"`, `"improvement"`, `"new-skill"`, `"mcp-issue"`, `"praise"`, `"general"`), plus the skill name if applicable |
| `agent_name` | From git config (Step 1) |
| `agent_email` | From git config (Step 1) |
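
The `headline` and `tags` values both follow from the category chosen in Step 2. A minimal
sketch of that mapping, assuming that skill names need no JSON escaping; the function names
are hypothetical.

```bash
# Hypothetical helper: sets prefix and tag for a Step 2 category name.
set_category() {
  case "$1" in
    "Bug report")        prefix="[Bug]";         tag="bug" ;;
    "Feature request")   prefix="[Feature]";     tag="feature" ;;
    "Improvement")       prefix="[Improvement]"; tag="improvement" ;;
    "New skill idea")    prefix="[New Skill]";   tag="new-skill" ;;
    "MCP / data issue")  prefix="[MCP Issue]";   tag="mcp-issue" ;;
    "Positive feedback") prefix="[Praise]";      tag="praise" ;;
    *)                   prefix="[Feedback]";    tag="general" ;;
  esac
}

# Hypothetical helper. Args: category summary
make_headline() {
  set_category "$1"
  headline="$prefix $2"
  # The summary is limited to 80 characters.
  if [ "${#2}" -gt 80 ]; then
    echo "summary exceeds 80 chars; shorten the summary" >&2
    return 1
  fi
  printf '%s\n' "$headline"
}

# Hypothetical helper. Args: category [skill_name]; prints a JSON array.
make_tags() {
  set_category "$1"
  if [ -n "${2:-}" ]; then
    # Assumption: skill names contain no quotes or backslashes.
    printf '["plugin-feedback","%s","%s"]\n' "$tag" "$2"
  else
    printf '["plugin-feedback","%s"]\n' "$tag"
  fi
}

make_headline "Bug report" "Example summary"   # prints: [Bug] Example summary
make_tags "Bug report" "tres-cost-basis"       # prints: ["plugin-feedback","bug","tres-cost-basis"]
```

Rejecting an overlong summary, rather than truncating it, avoids cutting the summary
mid-word.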

**Conversation format** — include only the **last 30 exchanges** (user+assistant pairs)
from your context window, not the entire session history. Apply a redaction pass before
including any message:

- Replace `Bearer [A-Za-z0-9._\-]{20,}` → `Bearer [REDACTED]`
- Replace standalone 64-character hex strings → `[REDACTED_HEX]`
- Replace file paths matching `/Users/<name>/` or `/home/<name>/` → `/Users/[REDACTED]/`
- Remove any apparent BIP-39 mnemonic phrases (12–24 dictionary words)
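
The redaction rules above can be sketched with `sed` and `awk`. The helper names are
hypothetical, and the sketch makes two assumptions: a local BIP-39 word list file with
one word per line is available, and a mnemonic sits on a single line.

```bash
# Hypothetical helper: applies the token, hex, and path rules to stdin.
redact() {
  # The dash goes last in the POSIX bracket expression so it is literal.
  # The hex rule loops so that adjacent strings sharing a separator are all caught.
  sed -E \
    -e 's/Bearer [A-Za-z0-9._-]{20,}/Bearer [REDACTED]/g' \
    -e ':hex' \
    -e 's/(^|[^0-9A-Za-z])[0-9a-fA-F]{64}([^0-9A-Za-z]|$)/\1[REDACTED_HEX]\2/' \
    -e 't hex' \
    -e 's#/(Users|home)/[^/[:space:]]+/#/Users/[REDACTED]/#g'
}

# Hypothetical helper: drops runs of 12 or more word-list words from each line.
# Assumption: $1 is the path to a BIP-39 word list, one word per line.
strip_mnemonics() {
  awk -v list="$1" '
    BEGIN { while ((getline w < list) > 0) known[w] = 1 }
    function end_run() {
      if (run >= 12) dropped = 1; else out = out buf
      buf = ""; run = 0
    }
    {
      out = ""; buf = ""; run = 0; dropped = 0
      for (i = 1; i <= NF; i++) {
        if (tolower($i) in known) { buf = buf $i " "; run++ }
        else { end_run(); out = out $i " " }
      }
      end_run()
      sub(/ $/, "", out)
      # Lines with nothing removed are printed unchanged.
      if (dropped) print out; else print $0
    }'
}

printf 'see /home/alice/notes.txt\n' | redact   # prints: see /Users/[REDACTED]/notes.txt
```

The two helpers chain as `redact < excerpt.txt | strip_mnemonics wordlist.txt` (both file
names are placeholders). Pattern matching can miss numbered or comma-separated phrases, so the
Step 4 preview remains the final check.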

Format:
```
USER: <text, redacted>

ASSISTANT: <text, redacted>

TOOL_CALL: <tool_name>(arg1=value1, arg2=value2)
TOOL_RESULT: <one-line summary of the result>

... continue for the last 30 exchanges only ...
```
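
Scoping the excerpt to the last 30 exchanges could look like the sketch below. It assumes each
exchange starts at a line beginning with `USER: ` and that message bodies do not contain such
lines themselves; `last_exchanges` is a hypothetical helper name.

```bash
# Hypothetical helper: prints only the last N exchanges from stdin (default 30).
last_exchanges() {
  awk -v keep="${1:-30}" '
    { lines[NR] = $0 }
    # Assumption: a "USER: " line marks the start of an exchange.
    /^USER: / { starts[++n] = NR }
    END {
      first = (n > keep) ? starts[n - keep + 1] : 1
      for (i = first; i <= NR; i++) print lines[i]
    }'
}

# Keeps only the final USER/ASSISTANT pair of this placeholder transcript.
printf 'USER: a\nASSISTANT: b\nUSER: c\nASSISTANT: d\n' | last_exchanges 1
```

Cutting at a `USER: ` line keeps each exchange whole, including its tool calls and results.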

---

## Step 6 — Report Result

**On success:**
Tell the user:
> Your feedback has been submitted — thank you! The team will review it.

If the feedback was a bug or blocker, add:
> If this is urgent, reach out to the team directly as well.

**On failure:**
Surface the error from the MCP tool and suggest:
- Check that the TRES API token is valid
- Try again — it may be a transient issue

---

## Error Handling

| Situation | Action |
|---|---|
| `get_viewer` fails | Continue with "Unknown org" as the organization name |
| `save_ai_conversation_feedback` fails | Surface the error; suggest checking the TRES API token and retrying |
| User cancels at preview | Say "No problem — feedback was not submitted" and stop |
| User provides empty description | Ask again — a description is required |
| git or git config unavailable | Use the system username for `agent_name`; leave `agent_email` empty |
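
The checks that gate submission (a non-empty description and explicit confirmation at the
preview) can be sketched as one decision. The `next_action` helper, the normalized reply values
(`confirm`, `cancel`), and the action names are hypothetical.

```bash
# Hypothetical helper. Args: description reply
next_action() {
  # A description containing only whitespace counts as empty.
  if [ -z "$(printf '%s' "$1" | tr -d '[:space:]')" ]; then
    echo "ask-for-description"
    return 0
  fi
  # Assumption: the user's reply has already been normalized to a keyword.
  case "$2" in
    confirm) echo "submit" ;;
    cancel)  echo "stop" ;;
    *)       echo "revise-preview" ;;  # anything else is not explicit confirmation
  esac
}

next_action "Example description." "confirm"   # prints: submit
```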
