---
name: tres-rollup-review
description: >
  Compute the EXACT sub-transaction impact of a rollup rule in TRES Finance — every
  filter applied — and flag genuine problems (zero matches, overlap, config mistakes)
  before the rule is created. Two modes. Mode A: a pre-create quality gate invoked by
  the tres-rollup-rules skill to vet proposed candidate rules. Mode B: standalone review
  of a rule someone submitted or of existing PENDING rules. Trigger this skill when the
  user says "review this rollup rule", "what would this rollup rule actually match",
  "preview the rollup impact", "how many transactions would this rule catch", "is this
  rollup rule valid", "validate my rollup rule", "check my pending rollup rules", or
  "review the rollup requests". Do NOT use this to design or propose new rollups — that
  is tres-rollup-rules. This skill only measures impact and flags issues; it never
  executes mutations.
compatibility: "Requires TRES Finance MCP connector"
---

# TRES Finance — Rollup Review

Take a fully-specified rollup rule and compute **exactly** which sub-transactions it
will claim — with every one of its filters applied — then flag genuine problems. You
do NOT design new rollups and you do NOT execute mutations.

All GraphQL runs through the **TRES Finance MCP connector** (`execute` tool). All
variable keys and nested input fields MUST use **camelCase**, never snake_case.

---

## What this adds over tres-rollup-rules

The `tres-rollup-rules` discovery step groups sub-txs only at the
(wallet, asset, direction) level — it never applies a single candidate's *full* filter
combination (fees + method_ids + subtx_type + amount bounds + counterparty +
excludeRollups together). This skill does exactly that, per rule, via the
`subTransactionRollupRulePreview` query (which runs the engine's real
`query_sub_transactions`), giving:

- the **exact** match count → the **zero-match gate** (a rule that matches nothing must
  not be created), and
- pre-create **overlap awareness**, so the user only ever sees viable proposals.

It is also usable **standalone** to review a rule someone submitted (Mode B) — a case
the discovery skill doesn't cover.

---

## Two modes

### Mode A — pre-create gate (invoked by `tres-rollup-rules`)

When `tres-rollup-rules` invokes this skill (via the Skill tool), these instructions
load into the **same** context that already holds the candidate rule objects. The
candidates are not passed as arguments; read them from the conversation above. Iterate
over them **one at a time**; for each, run the checks below and emit exactly one
verdict:

- **PASS** — clean, ready to propose (include the exact sub-tx + parent-tx count).
- **DROP** — matches 0 sub-txs; must not be created.
- **FIX** — a config problem with the exact change (e.g. "minAmount > maxAmount",
  "recipientIdentifier on an INFLOW rule — should be senderIdentifier").

Overlaps are reported as **notes**, not DROP/FIX (see Check 2). Produce one verdict line
per candidate, then control returns to `tres-rollup-rules` Step 2.5.
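
A minimal sketch of the one-verdict-per-candidate decision. The helper `verdict` and its
parameters are hypothetical. Testing the zero-match gate before FIX is an assumption
taken from Check 1 (a zero count is a DROP, with the culprit named as the reason).

```python
from typing import Optional, Tuple


def verdict(sub_tx_count: int, tx_count: int,
            config_problem: Optional[str] = None) -> Tuple[str, str]:
    """Hypothetical helper: return (verdict, detail) for one candidate."""
    # Assumption: the zero-match gate wins, and any known config problem
    # is carried along as part of the DROP reason.
    if sub_tx_count == 0:
        reason = "matches 0 sub-txs as configured"
        return "DROP", f"{reason} ({config_problem})" if config_problem else reason
    if config_problem:
        return "FIX", config_problem
    # Overlap is deliberately not an input: it only ever produces a note.
    return "PASS", f"{sub_tx_count}/{tx_count} sub-txs"
```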

### Mode B — standalone review (when asked to review submitted/pending rules)

Fetch pending rules and review each; produce a per-rule findings summary.

```graphql
# Fetch up to 50 pending rules; `rule` holds the filter JSON (snake_case).
query PendingRollupRules {
  subTransactionRollupRule(status: "Pending", limit: 50) {
    totalCount
    results { id name interval startDate endDate status rule createdBy createdAt }
  }
}
```

The status filter is title-case (`"Pending"`, `"Active"`, `"Disabled"`). If
`totalCount` is 0, say "No pending rollup requests in this org" and stop.
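
One way to handle the response, as a sketch. It assumes `data` is the GraphQL `data`
object for the query above. The helper name and the truncation message are
hypothetical; the truncation case arises because the query caps `results` at 50.

```python
from typing import List, Tuple


def pending_review_queue(data: dict) -> Tuple[List[dict], str]:
    """Hypothetical helper: return (rules to review, message for the user)."""
    page = data["subTransactionRollupRule"]
    total, rules = page["totalCount"], page["results"]
    if total == 0:
        return [], "No pending rollup requests in this org"
    if total > len(rules):
        # Assumption: totalCount ignores `limit`, so a gap means truncation.
        return rules, f"Showing {len(rules)} of {total} pending rules"
    return rules, ""
```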

---

## Ground truth — how a rule selects sub-transactions

A rule claims sub-transactions matching ALL of (this mirrors the engine's
`query_sub_transactions`):

- `belongsTo_In: [internal_account_id]`, `asset_In: [asset_id]` (the asset KEY),
  `platform` matches, `balanceFactor` matches `balance_factor`
- already-rolled-up (`excludeRollups`) and derived/locked/synced sub-txs excluded
- `fees`: `EXCLUDE` drops GAS/FEE, `ONLY` keeps only GAS/FEE, `INCLUDE` keeps all
- optional narrowing: `method_ids`, `min_amount`/`max_amount`, `subtx_type`,
  `sender_identifier`/`recipient_identifier`,
  `original_sender_prefix`/`original_recipient_prefix`

The rule JSON (as stored / returned) uses snake_case. `balance_factor = -1` is
**OUTFLOW**, `+1` is **INFLOW** — get this right or every direction check is backwards.
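
The selection criteria can be read as a single AND predicate. This is a mental model,
not the engine's code: the flat `sub` field names and the `ineligible` flag are this
sketch's own.

```python
FEE_TYPES = {"gas", "fee"}


def claims(rule: dict, sub: dict) -> bool:
    """Hypothetical model: does a snake_case rule claim this sub-tx?"""
    # Wallet, asset key, platform and direction must all match.
    scope = [("internal_account_id", "belongs_to"), ("asset_id", "asset"),
             ("platform", "platform"), ("balance_factor", "balance_factor")]
    if any(rule[r] != sub[s] for r, s in scope):
        return False
    # This sketch's own flag standing in for rolled-up/derived/locked/synced sub-txs.
    if sub.get("ineligible"):
        return False
    is_fee = sub["type"] in FEE_TYPES
    if (rule["fees"] == "EXCLUDE" and is_fee) or (rule["fees"] == "ONLY" and not is_fee):
        return False
    # Optional narrowing: an unset field does not filter anything.
    if rule.get("method_ids") and sub.get("method_id") not in rule["method_ids"]:
        return False
    if rule.get("min_amount") is not None and sub["amount"] < rule["min_amount"]:
        return False
    if rule.get("max_amount") is not None and sub["amount"] > rule["max_amount"]:
        return False
    if rule.get("subtx_type") and sub["type"] != rule["subtx_type"].lower():
        return False
    for side in ("sender", "recipient"):
        exact = rule.get(f"{side}_identifier")
        if exact and sub.get(side) != exact:
            return False
        prefix = rule.get(f"original_{side}_prefix")
        if prefix and not sub.get(f"original_{side}", "").startswith(prefix):
            return False
    return True
```

Use it to reason about why a sub-tx is in or out; take the reported count from Check 1.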

### Verified subTransaction filter names

| Intent | Filter |
|---|---|
| Wallet | `belongsTo_In: [ID]` |
| Asset by key | `asset_In: [ID]` |
| Direction | `balanceFactor: Float` (-1 / 1) |
| Min / max amount | `amount_Gte` / `amount_Lte` |
| Sender / recipient | `sender_Identifier_In: [String]` / `recipient_Identifier_In: [String]` |
| Method id | `tx_MethodId: String` (single) / `tx_Classification_MethodId_In: [String]` |
| Sub-tx type | `type: String` / `type_In: [String]` (lowercase FinancialAction value) |
| Exclude already-rolled-up | `excludeRollups: true` |
| Exclude gas/fee | `excludeGasFees: true` |
| Dates | `timestamp_Gte` / `timestamp_Lte` (DateTime) |

`type` / `type_In` take the **lowercase** FinancialAction value (`"gas"`, `"fee"`,
`"reward"`, …), the opposite casing from the rule's UPPERCASE `subtxType` enum. A rule's
`subtx_type` can therefore be counted exactly (`type: "<value>"`), while `fees: ONLY` is
approximated by `type_In: ["gas", "fee"]`.

> Gotcha: `fees: ONLY` already selects GAS+FEE, so a gas/fee rollup needs `fees: ONLY`
> alone — adding `subtxType: GAS` on top is redundant (and narrows to GAS, dropping FEE).
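
A sketch of how `fees` and `subtxType` could translate into those filters. The helper is
hypothetical, and it assumes that lowercasing the enum name yields the FinancialAction
value and that `type` and `type_In` are combined with AND.

```python
from typing import Optional


def type_filters(fees: str, subtx_type: Optional[str] = None) -> dict:
    """Hypothetical helper: map fees/subtxType to subTransaction filters."""
    filters = {}
    if fees == "EXCLUDE":
        filters["excludeGasFees"] = True
    elif fees == "ONLY":
        filters["type_In"] = ["gas", "fee"]
    # INCLUDE keeps everything, so it adds no filter.
    if subtx_type:
        # Assumption: the lowercase enum name is the FinancialAction value.
        filters["type"] = subtx_type.lower()
    return filters
```

`type_filters("ONLY", "GAS")` emits both `type_In` and `type: "gas"`, so under AND
semantics only GAS survives, which is the gotcha above.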

**`typeId` is NOT a rule filter here.** `type_id` is only the rollup rule's id **when
paired with** `type_In: ["rollup", "rollup_fee"]`. On other types it means something
else entirely. To inspect what an existing rollup rule produced, query
`type_In: ["rollup","rollup_fee"], typeId: "<rule_id>"` — never `typeId` alone.
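
A small sketch that makes the pairing hard to forget by always emitting both arguments.
The function name is hypothetical; the values are inlined as literals so that no GraphQL
variable types have to be assumed.

```python
import json


def produced_query(rule_id) -> str:
    """Hypothetical helper: count query for what a rollup rule produced."""
    types = json.dumps(["rollup", "rollup_fee"])
    type_id = json.dumps(str(rule_id))  # quoted string literal
    return (f"query {{ subTransaction(type_In: {types}, typeId: {type_id}) "
            "{ totalCount } }")
```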

**Sentinel dates (operational note):** if `startDate == "0001-01-01"` or
`endDate == "9999-12-31"`, omit that bound (don't pass the sentinel — it may not parse).
Unbounded dates are normal and preferred; they are NOT a finding.
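
A minimal sketch of the sentinel handling, assuming dates arrive as `YYYY-MM-DD` strings
on the rule record (the helper name is hypothetical):

```python
SENTINELS = {"startDate": "0001-01-01", "endDate": "9999-12-31"}


def date_bounds(record: dict) -> dict:
    """Hypothetical helper: keep only real date bounds."""
    # Missing, null and sentinel values all mean "unbounded", so the key is omitted.
    return {key: record[key] for key, sentinel in SENTINELS.items()
            if record.get(key) not in (None, sentinel)}
```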

**Evidence:** the on-chain hash is `tx.identifier` (sub-select `tx { identifier }`),
never `typeId`. For examples also pull `amount`, `sender { identifier }`,
`recipient { identifier }`, `asset { symbol key }`.

---

## Scope — DISABLED rules are out of scope

Only **Active** and **Pending** rules are live. Never query, compare against, or flag
DISABLED rules (they're superseded versions).

---

## The checks

### Check 1 — Exact impact (the core; always run)

Get the ground-truth count straight from the engine via the
`subTransactionRollupRulePreview` query — it runs the real `query_sub_transactions`
with **all** of the rule's filters applied server-side, so you never reconstruct
filters by hand:

```graphql
# Engine-side preview: what the rule would roll up on its next run.
query RollupPreview($rule: RollupRuleInputType!, $startDate: Date, $endDate: Date, $interval: Interval) {
  subTransactionRollupRulePreview(rule: $rule, startDate: $startDate, endDate: $endDate, interval: $interval) {
    subTransactionCount # matching sub-txs
    transactionCount    # distinct parent txs
  }
}
```

Pass the candidate's rule object verbatim as `$rule`, in the **same camelCase shape as the
create mutation** (`internalAccountId`, `assetId`, `platform` + `balanceFactor` + `fees`
as enum NAMES like `OUTFLOW`/`ONLY`, plus any
`methodIds`/`subtxType`/`minAmount`/`maxAmount`/identifiers). A stored rule (Mode B) comes
back in snake_case, so convert it to this shape first. **Always pass `$interval`**, set to
the candidate's interval (`DAY` or `MONTH`); it governs how the eligibility-window
boundary is normalized, so a MONTH rule and a DAY rule over the same data can return
different counts. `startDate`/`endDate` are optional `YYYY-MM-DD` values; omit them for
the rule's full unbounded range.
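
Stored rule JSON is snake_case with a numeric `balance_factor`, so a sketch of building
the preview variables from it might look like this. The helper names are hypothetical;
confirm the field names in `RollupRuleInputType` with `introspect`.

```python
DIRECTIONS = {-1: "OUTFLOW", 1: "INFLOW"}


def camel(key: str) -> str:
    head, *rest = key.split("_")
    return head + "".join(part.capitalize() for part in rest)


def preview_variables(stored_rule: dict, interval: str) -> dict:
    """Hypothetical helper: stored snake_case rule -> RollupPreview variables."""
    # Null fields are dropped rather than sent as filters.
    rule = {camel(k): v for k, v in stored_rule.items() if v is not None}
    rule["balanceFactor"] = DIRECTIONS[int(rule["balanceFactor"])]
    for key in ("platform", "fees", "subtxType"):
        if key in rule:
            rule[key] = rule[key].upper()  # enum NAMES are UPPERCASE
    # No startDate/endDate here, i.e. the unbounded range.
    return {"rule": rule, "interval": interval.upper()}
```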

The count is **what the rule would actually roll up on its next run**, not raw all-time
matches: the engine funnels the window through its own eligibility logic, so the
**current incomplete period and the unsynced/buffer tail are excluded**.
`transactionCount` is the distinct parent-tx count. (Already-rolled-up sub-txs are also
excluded — for what an *existing* rule has already produced, see the existing-rule
section below.)

- **subTransactionCount == 0 → DROP (Mode A) / blocking flag (Mode B):** "matches 0
  sub-txs as configured" — name the filters that zero it out (common culprits:
  `minAmount > maxAmount`, an identifier on the wrong direction, or an inverted date
  range). The reason is the useful part.
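
One possible way to find the culprit is a leave-one-out probe: rerun the preview with one
optional filter removed at a time. This technique is a suggestion, not something the
engine provides. `count` is a hypothetical callable that runs the preview query and
returns `subTransactionCount`, and the identifier and prefix key names are assumed
camelCase forms of the stored fields.

```python
from typing import Callable, List

# Assumed camelCase names of the optional narrowing filters.
OPTIONAL = ("methodIds", "subtxType", "minAmount", "maxAmount",
            "senderIdentifier", "recipientIdentifier",
            "originalSenderPrefix", "originalRecipientPrefix")


def zeroing_filters(rule: dict, count: Callable[[dict], int]) -> List[str]:
    """Hypothetical helper: filters whose removal alone restores matches."""
    culprits = []
    for key in OPTIONAL:
        if key in rule:
            relaxed = {k: v for k, v in rule.items() if k != key}
            if count(relaxed) > 0:
                culprits.append(key)
    return culprits
```

An empty result means no single optional filter is responsible; look at filter
combinations, the date range, or the wallet/asset/direction scope instead.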

> **If `subTransactionRollupRulePreview` is not in this org's MCP schema** (confirm with
> `validate_query` or `introspect`), fall back to a fully-filtered count query: a single
> `subTransaction(... excludeRollups: true ...)` that applies every one of the rule's
> filters using the verified filter-name table above, selecting only `totalCount`. This
> is slightly less precise than the engine preview (it does not exclude the incomplete
> period / buffer tail), so say so when you report the number and prefix it with `~`.
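
A sketch of assembling the fallback arguments from a camelCase rule, using only names
from the filter table. The helper is hypothetical. Fields with no verified filter name
are returned separately so they can be reported instead of silently dropped.

```python
from typing import List, Optional, Tuple

UNMAPPED = ("platform", "originalSenderPrefix", "originalRecipientPrefix")


def fallback_filters(rule: dict, start: Optional[str] = None,
                     end: Optional[str] = None) -> Tuple[dict, List[str]]:
    """Hypothetical helper: return (subTransaction args, unmapped rule fields)."""
    args = {
        "belongsTo_In": [rule["internalAccountId"]],
        "asset_In": [rule["assetId"]],
        "balanceFactor": {"OUTFLOW": -1.0, "INFLOW": 1.0}[rule["balanceFactor"]],
        "excludeRollups": True,
    }
    if rule["fees"] == "EXCLUDE":
        args["excludeGasFees"] = True
    elif rule["fees"] == "ONLY":
        args["type_In"] = ["gas", "fee"]
    if rule.get("subtxType"):
        args["type"] = rule["subtxType"].lower()
    methods = rule.get("methodIds") or []
    if len(methods) == 1:
        args["tx_MethodId"] = methods[0]
    elif methods:
        args["tx_Classification_MethodId_In"] = list(methods)
    for field, arg in (("minAmount", "amount_Gte"), ("maxAmount", "amount_Lte")):
        if rule.get(field) is not None:
            args[arg] = rule[field]
    for side in ("sender", "recipient"):
        if rule.get(f"{side}Identifier"):
            args[f"{side}_Identifier_In"] = [rule[f"{side}Identifier"]]
    # start/end are DateTime values; pass None to omit a bound.
    if start:
        args["timestamp_Gte"] = start
    if end:
        args["timestamp_Lte"] = end
    return args, [field for field in UNMAPPED if rule.get(field)]
```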

### Check 2 — Overlap (informational, NOT a hard limit)

Another **Active/Pending** rule (or another candidate) on the same `internalAccountId` +
`assetId` + `platform` + `balanceFactor` with intersecting dates and non-disjoint
filters can claim some of the same sub-txs. This is **not** blocking: the engine
processes rules one by one, ordered by id (PK), so a sub-tx matching multiple rules is
always claimed by the same rule. Surface it as a note (other rule name + id, up to 3
example tx hashes) so the user is aware; never DROP or force a split for overlap
alone.
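
A conservative sketch of the overlap test: it reports a possible overlap unless a filter
pair is provably disjoint. The helper takes records with `status`, `startDate`, `endDate`,
and a camelCase `rule` (stored rule JSON is snake_case, so convert it first), with amounts
passed as numbers and `None` for an open bound, and identifier/prefix disjointness is
left out for brevity.

```python
SCOPE = ("internalAccountId", "assetId", "platform", "balanceFactor")


def intersects(lo_a, hi_a, lo_b, hi_b) -> bool:
    """Closed ranges intersect; None means unbounded on that side."""
    return ((lo_a is None or hi_b is None or lo_a <= hi_b)
            and (lo_b is None or hi_a is None or lo_b <= hi_a))


def may_overlap(a: dict, b: dict) -> bool:
    """Hypothetical helper: could two rules claim the same sub-tx?"""
    # Disabled rules are out of scope; candidates have no status yet.
    if any(r.get("status", "").lower() == "disabled" for r in (a, b)):
        return False
    ra, rb = a["rule"], b["rule"]
    if any(ra[key] != rb[key] for key in SCOPE):
        return False
    # YYYY-MM-DD strings sort chronologically, so plain comparison works.
    if not intersects(a.get("startDate"), a.get("endDate"),
                      b.get("startDate"), b.get("endDate")):
        return False
    if not intersects(ra.get("minAmount"), ra.get("maxAmount"),
                      rb.get("minAmount"), rb.get("maxAmount")):
        return False
    if {ra["fees"], rb["fees"]} == {"ONLY", "EXCLUDE"}:
        return False
    if ra.get("subtxType") and rb.get("subtxType") and ra["subtxType"] != rb["subtxType"]:
        return False
    if ra.get("methodIds") and rb.get("methodIds"):
        return bool(set(ra["methodIds"]) & set(rb["methodIds"]))
    return True
```

A `True` result only justifies a note, and the note still needs example tx hashes.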

**No separate config-validation check.** Date order, identifiers on the wrong direction,
mutually exclusive prefixes, and a bad `cutoffTime` are enforced by the create mutation
(returned as blocking `validationIssues`), so don't re-validate them here. A start date
set to clear a locked period is a **good** use, not a flag (leave the end date open).

### Existing-rule impact (Mode B — reviewing an Active/Pending rule)

Do NOT call an existing rule useless because Check 1 returns a low count. A running rule
has already rolled up its pool, and those rollups are excluded from Check 1 — so a rule
that has been doing its job shows only the few recent un-rolled sub-txs. Also count what
it **produced**:
`subTransaction(type_In: ["rollup","rollup_fee"], typeId: "<rule_id>") { totalCount }`.
Report both: "currently matches N new sub-txs; has already produced M rollups". A rule
is ineffective only if it has produced almost nothing **and** matches almost nothing now.
(If its filter looks stale, e.g. a `methodId` that no longer matches new txs, say *that*,
with the produced-vs-current numbers, rather than "useless".)
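
A minimal sketch of combining the two counts. The helper and its `near_zero` threshold
are hypothetical, since this skill does not define a numeric cutoff.

```python
from typing import Tuple


def existing_rule_impact(current: int, produced: int,
                         near_zero: int = 0) -> Tuple[str, bool]:
    """Hypothetical helper: return (impact line, is the rule ineffective?)."""
    line = (f"currently matches {current} new sub-txs; "
            f"has already produced {produced} rollups")
    # Both counts must be at or below the assumed threshold.
    ineffective = current <= near_zero and produced <= near_zero
    return line, ineffective
```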

---

## Output

**Mode A:** one line per candidate back to `tres-rollup-rules`:
`<#> <name>: PASS (<subtx>/<tx> sub-txs)` / `DROP — <reason>` / `FIX — <change>`, plus any
overlap notes. `<subtx>` is `subTransactionCount` and `<tx>` is `transactionCount`.
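
A sketch of rendering that line. The helper is hypothetical, and placing each overlap
note on its own indented line is an assumption about layout.

```python
from typing import Sequence


def verdict_line(index: int, name: str, verdict: str, detail: str,
                 notes: Sequence[str] = ()) -> str:
    """Hypothetical helper: `detail` is "<subtx>/<tx>" for PASS, else reason/change."""
    if verdict == "PASS":
        body = f"PASS ({detail} sub-txs)"
    else:
        body = f"{verdict} \u2014 {detail}"  # dash separator from the format above
    # Assumed layout: one indented line per overlap note.
    lines = [f"{index} {name}: {body}"] + [f"  note: {note}" for note in notes]
    return "\n".join(lines)
```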

**Mode B:** one findings block per rule. Flat bullet list, each bullet with concrete
evidence; omit a check that found nothing. Always include the impact line. If clean:
"Reviewed *<name>* (id <id>) — matches ~<count> sub-txs across ~<tx count> txs. No
issues."

---

## Rules

- Never query, compare against, or flag DISABLED rules.
- Never propose new rollups or optimizations — that's `tres-rollup-rules`. You only
  compute impact and flag problems.
- Never execute mutations.
- Every flag carries evidence (a count, a date, a config value, or a tx hash).
