---
name: tres-rollup-rules
description: >
  Analyze an organization's sub-transaction patterns in TRES Finance, identify groups of
  repetitive transactions, and propose data-driven rollup rules that consolidate them into
  one aggregated entry per interval (daily or monthly) for cleaner ERP integration. Also
  lists and deletes rollup rules. Trigger this skill whenever the user asks about rollup
  rules, transaction aggregation, consolidating transactions, reducing transaction noise,
  rolling up gas fees, rolling up staking rewards, rolling up micro-transactions, or
  collapsing many small ledger entries into fewer summary entries. Also trigger on "create
  a rollup rule", "suggest rollup rules", "what should I roll up", "show my rollup rules",
  "delete a rollup rule", "aggregate transactions", "too many transactions", "reduce
  transaction count", "roll up fees", "daily rollup", "monthly rollup". If a wallet has too
  many transactions, high-frequency activity, or noisy ledger entries, proactively suggest
  rollup rules. For computing the EXACT impact of a single already-specified rule or
  reviewing submitted/pending rules, use the tres-rollup-review skill instead.
compatibility: "Requires TRES Finance MCP connector"
---

# TRES Finance — Rollup Rules

Analyze an organization's sub-transaction patterns, identify groups of repetitive
transactions, and propose rollup rules that consolidate them into a single entry per
interval for cleaner ERP integration. This is a **data-driven discovery** flow — you find
the candidates from the data, validate each against real transactions, then present and
create them.

A rollup rule is keyed on FOUR dimensions that together define exactly which
sub-transactions it claims:
**internalAccount (wallet) + asset KEY + platform + balanceFactor (direction)**.
Optional discriminating filters (fees, methodIds, subtxType, amount bounds,
counterparties) narrow it further. Everything you discover and propose must map onto this
shape — see the Rule Field Reference at the bottom.
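
One way to picture the key is as a small hashable record. This is a minimal sketch;
`RuleKey` is a hypothetical local helper, not part of the TRES API, and the wallet id is
sample data.

```python
from dataclasses import dataclass


@dataclass(frozen=True)  # frozen + eq makes instances hashable, so they fit in a set
class RuleKey:
    """Hypothetical helper: the four fields that define what a rule claims."""

    internal_account_id: int  # wallet id
    asset_id: str  # asset KEY, not the asset class or symbol
    platform: str
    balance_factor: str  # "INFLOW" or "OUTFLOW"


eth_out = RuleKey(123, "ethereum_native", "ETHEREUM", "OUTFLOW")
eth_in = RuleKey(123, "ethereum_native", "ETHEREUM", "INFLOW")

# Changing any one field gives a different key; repeating all four gives the same key.
distinct_keys = {eth_out, eth_in, RuleKey(123, "ethereum_native", "ETHEREUM", "OUTFLOW")}
```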

A rollup is **non-destructive**: the original raw sub-transactions are always preserved
and visible in the **Rollup Breakdown** report.

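All GraphQL runs through the **TRES Finance MCP connector** (`execute` tool; run
`validate_query` first when unsure). All variable keys and nested input fields MUST use
**camelCase** (e.g. `internalAccountId`, `balanceFactor`), NEVER snake_case. Suffixed filter
arguments (e.g. `timestamp_Gte`) and `groupBy` string values (e.g. `"belongs_to"`) are used
exactly as written in this skill.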
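
Existing rules come back with a snake_case `rule` config (Step 1b), so reusing one as input
means converting its keys and mapping `balance_factor` (`-1` / `+1` in the stored rule) to
the mutation's `OUTFLOW` / `INFLOW` enum. A minimal sketch of the key conversion, assuming
the config is already parsed into a dict; `to_camel` and `camelize` are hypothetical helper
names.

```python
def to_camel(key: str) -> str:
    """Hypothetical helper: convert one snake_case key to camelCase."""
    head, *rest = key.split("_")
    return head + "".join(part.capitalize() for part in rest)


def camelize(value):
    """Hypothetical helper: convert dict KEYS recursively, leaving values untouched."""
    if isinstance(value, dict):
        return {to_camel(k): camelize(v) for k, v in value.items()}
    if isinstance(value, list):
        return [camelize(item) for item in value]
    return value  # e.g. the asset key "ethereum_native" must stay as-is


rule_input = camelize({"internal_account_id": 123, "asset_id": "ethereum_native"})
```

Apply this to rule configs only. Running it on a filter name such as `timestamp_Gte` would
remove the underscore that name needs.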

---

## Routing

- **"Suggest / create / propose rollup rules"**, **"too many transactions"**, **"roll up
  X"** → run the full discovery pipeline (Steps 0–6 below). This is the main flow.
- **"Show / list my rollup rules"** → Section A (List existing rules), then stop.
- **"Delete a rollup rule"** → Section C (Delete rules).
- **"Review this specific rule" / "what would this rule match"** → hand off to the
  **tres-rollup-review** skill.

---

## Step 0 — Confirm Scope

Establish scope with the user, but keep it light: scope applies only to the analysis, and
the rules themselves are usually open-ended.

### Analysis window (OPTIONAL)
A period only narrows the *discovery* queries so you look at recent, representative
activity. It is NOT required, and it is NOT the rule's date range.
- "Q1 2025" → start: `2025-01-01T00:00:00Z`, end: `2025-03-31T23:59:59Z`
- "last 3 months" → compute from today

If the user gives no period, analyze all history — that is fine and common.
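
Both phrasings above can be turned into the `ts_Gte` / `ts_Lte` query variables with a
little calendar arithmetic. This sketch assumes calendar quarters and UTC day boundaries;
the function names are hypothetical.

```python
import calendar
from datetime import date


def quarter_window(year: int, quarter: int) -> dict:
    """Hypothetical helper: UTC bounds of a calendar quarter (assumes no fiscal offset)."""
    first = 3 * (quarter - 1) + 1
    last = first + 2
    last_day = calendar.monthrange(year, last)[1]
    return {
        "ts_Gte": f"{year}-{first:02d}-01T00:00:00Z",
        "ts_Lte": f"{year}-{last:02d}-{last_day:02d}T23:59:59Z",
    }


def last_months_window(today: date, months: int) -> dict:
    """Hypothetical helper: from `months` months ago through the end of `today`."""
    year, month0 = divmod(today.year * 12 + today.month - 1 - months, 12)
    # Clamp the day so that, e.g., May 31 minus 3 months lands on the last day of February.
    day = min(today.day, calendar.monthrange(year, month0 + 1)[1])
    start = date(year, month0 + 1, day)
    return {
        "ts_Gte": f"{start.isoformat()}T00:00:00Z",
        "ts_Lte": f"{today.isoformat()}T23:59:59Z",
    }
```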

### Rule date range (PREFER OPEN-ENDED)
The rules you create should normally have **no start/end date** — they default to "from the
beginning of time, indefinitely" so they keep catching matching transactions going
forward. Only set `startDate`/`endDate` when the user explicitly wants the rule bounded.

### Wallets (optional, default: all)
The user may scope to specific wallets.

### Asset classes (optional, default: all non-spam)
The user may scope to specific asset classes (e.g. "just stablecoins", "ETH"). Remember: a
class (e.g. USDC) can span many asset keys/chains, but each rule targets ONE key — see the
asset-class bridge in Step 2.

### Clustering guidance (optional)
Hints like "focus on gas fees", "ignore staking rewards under $10", "group ETH transfers
by methodId".

**Confirm scope briefly, then start:**
> "I'll look for rollup candidates across **all wallets** and **all assets** (analyzing
> **all history**). Rules I propose will be open-ended unless you want them date-bounded.
> Starting now."

---

## Step 1 — Inventory

Run these (in parallel where possible).

### 1a. Wallets
```graphql
query Wallets {
  internalAccount {
    totalCount
    results { id name identifier parentPlatform platforms balancesCount status }
  }
}
```
Collect each wallet's `id` (integer); it becomes the rule's `internalAccountId`. Use
`platforms` (list) and `parentPlatform` (string); wallets have no singular `platform`
field.

### 1b. Existing rollup rules (so you don't duplicate coverage)
```graphql
query ExistingRules {
  subTransactionRollupRule {
    totalCount
    results { id name interval status startDate endDate createdBy lastSuccessfulRunAt rule }
  }
}
```
`rule` is the JSON config (`internal_account_id`, `asset_id`, `platform`, `balance_factor`,
`fees`, …). Note which (account, assetKey, direction) tuples are already covered by
**Active** or **Pending** rules — skip those. Ignore **Disabled** rules (they are
superseded versions, not live coverage). Also study the existing rule **names** here to
learn the org's naming convention (see Naming below).
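
The coverage check amounts to building a set from the live rules. A minimal sketch, assuming
`rule` arrives as a parsed dict; `covered_tuples` and the sample rows are illustrative.

```python
def covered_tuples(rules: list[dict]) -> set[tuple]:
    """Hypothetical helper: (account, assetKey, direction) tuples with live coverage."""
    covered = set()
    for row in rules:
        # Only Active and Pending rules count; Disabled ones are superseded versions.
        if row["status"].lower() not in {"active", "pending"}:
            continue
        cfg = row["rule"]  # assumed to be a dict, not a JSON string
        covered.add((cfg["internal_account_id"], cfg["asset_id"], cfg["balance_factor"]))
    return covered


# Sample data, not real rules.
existing = [
    {"status": "Active", "rule": {"internal_account_id": 123,
     "asset_id": "ethereum_native", "balance_factor": -1}},
    {"status": "Disabled", "rule": {"internal_account_id": 123,
     "asset_id": "base_native", "balance_factor": 1}},
]
covered = covered_tuples(existing)
```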

### 1c. Total sub-transactions in scope
```graphql
query InScope($ts_Gte: DateTime, $ts_Lte: DateTime) {
  subTransaction(timestamp_Gte: $ts_Gte, timestamp_Lte: $ts_Lte) { totalCount }
}
```
(Omit the timestamp args entirely when analyzing all history.)

Report: "Found X wallets, Y existing rules (Z active), N sub-transactions in scope."

---

## Step 2 — Discovery (the core analysis)

Use aggregation queries to find the (wallet, asset, platform, direction) groups with the
highest volume of repetitive sub-transactions, then drill into discriminating filters.

### Filter-name reference (verified — use these EXACT names)
- Wallet: `belongsTo_In: [ID]` (array, even for one id)
- Asset by key: `asset_In: [ID]` (array of asset KEYS, e.g. `["ethereum_native"]`)
- Asset class: `asset_AssetClass_In: [ID]`
- Direction: `balanceFactor: Float` (`-1` = OUTFLOW, `1` = INFLOW)
- Amount: `amount_Gte` / `amount_Lte`; fiat: `fiatValue_Gte` / `fiatValue_Lte`
- Counterparty: `sender_Identifier_In: [String]`, `recipient_Identifier_In: [String]`
- Method: `tx_MethodId: String` (single) or group by `tx__method_id`
- Sub-tx type: `type: String` / `type_In: [String]` (FinancialAction). Filter with the
  **lowercase** value (`"gas"`, `"reward"`, …), unlike the mutation's UPPERCASE `subtxType`
  enum. `groupBy: ["type"]` works too.
- Dates: `timestamp_Gte` / `timestamp_Lte`
- Exclude already-rolled-up sub-txs: `excludeRollups: true`
- Exclude gas/fee sub-txs: `excludeGasFees: true`; exclude spam: `excludeSpam: true`
- Internal transfers only: `internalTransfer: true`

### Always exclude already-rolled-up sub-txs
Add `excludeRollups: true` to every discovery/count query. It drops ROLLUP / ROLLUP_FEE
sub-txs so your counts reflect what a *new* rule would actually capture — matching the
rollup engine's own selection. Without it, groups a prior rule already rolled up would be
double-counted. (`onlyRollup: false` does NOT do this — it's a no-op.) To inspect what an
existing rule produced, query `type_In: ["rollup", "rollup_fee"], typeId: "<rule_id>"` —
`typeId` only means the rollup rule id when paired with a rollup `type`.

### 2a. Group by the rule's real key (wallet id + asset key + platform + direction)
```graphql
query GroupByKey($ts_Gte: DateTime, $ts_Lte: DateTime) {
  subTransaction(
    timestamp_Gte: $ts_Gte, timestamp_Lte: $ts_Lte,
    excludeRollups: true,
    groupBy: ["belongs_to", "asset", "platform", "balance_factor"],
    aggregations: [
      { field: id, function: COUNT, alias: "count" },
      { field: fiatValue, function: AVG, alias: "avgFiat" }
    ]
  ) {
    groupedAggregations { groupKey results { alias value } }
  }
}
```
`groupKey` gives you the wallet **id** (→ `internalAccountId`), the asset **key** (→
`assetId`), platform, and balanceFactor. These are exactly the four key fields a rule needs,
so you never have to guess from names or symbols. Groups under ~50 sub-txs are rarely worth
a rule.

### The asset-class bridge
Users think in asset *classes* ("roll up all our USDC"); a rule targets one asset *key*.
When the user scopes by class, you may first group by `asset__asset_class__symbol` to
prioritize, but you **must** then expand each promising class into its concrete asset keys
(Step 2a already returns keys) and propose **one rule per (wallet, assetKey, platform,
direction)**. In the report, surface the sibling keys on the same wallet so the user sees
which variants each rule does and does not cover.
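
Finding the sibling keys is a lookup over the candidates you already have. A minimal sketch,
assuming you have built a key-to-class map (`class_of`, hypothetical); the Base key in the
sample is a placeholder, not a real address.

```python
def sibling_keys(target: dict, candidates: list[dict], class_of: dict) -> list[str]:
    """Hypothetical helper: other keys of the same class on the same wallet."""
    target_class = class_of[target["assetId"]]
    return sorted({
        c["assetId"]
        for c in candidates
        if c["internalAccountId"] == target["internalAccountId"]
        and c["assetId"] != target["assetId"]
        and class_of[c["assetId"]] == target_class
    })


eth_usdc = "ethereum_0xa0b86991c6218b36c1d19d4a2e9eb0ce3606eb48"
base_usdc = "base_PLACEHOLDER"  # hypothetical key for illustration only
class_of = {eth_usdc: "USDC", base_usdc: "USDC", "ethereum_native": "ETH"}
candidates = [{"internalAccountId": 123, "assetId": key} for key in class_of]

# A rule on eth_usdc does NOT cover the keys listed here.
uncovered = sibling_keys(candidates[0], candidates, class_of)
```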

### 2b. Drill down by methodId (per significant group)
```graphql
query DrillMethod($ts_Gte: DateTime, $ts_Lte: DateTime, $belongsTo_In: [ID], $asset_In: [ID], $balanceFactor: Float) {
  subTransaction(
    timestamp_Gte: $ts_Gte, timestamp_Lte: $ts_Lte,
    belongsTo_In: $belongsTo_In, asset_In: $asset_In, balanceFactor: $balanceFactor,
    excludeRollups: true,
    groupBy: ["tx__method_id"],
    aggregations: [
      { field: id, function: COUNT, alias: "count" },
      { field: amount, function: AVG, alias: "avgAmount" },
      { field: amount, function: MAX, alias: "maxAmount" }
    ]
  ) {
    groupedAggregations { groupKey results { alias value } }
  }
}
```
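
The variables for this query use the filter forms (arrays of IDs, numeric direction) rather
than the rule's enum forms. A minimal sketch of that mapping; `drill_variables` is a
hypothetical helper.

```python
BALANCE_FACTOR = {"OUTFLOW": -1, "INFLOW": 1}


def drill_variables(wallet_id: int, asset_key: str, direction: str, window=None) -> dict:
    """Hypothetical helper: build the variables for the DrillMethod query."""
    variables = {
        "belongsTo_In": [str(wallet_id)],  # an array, even for one id
        "asset_In": [asset_key],  # asset KEYS, not symbols
        "balanceFactor": BALANCE_FACTOR[direction],
    }
    # Add ts_Gte / ts_Lte only when an analysis window was given.
    variables.update(window or {})
    return variables
```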

### 2c. Drill down by sub-tx type (optional)
Repeat the Step 2b query with `groupBy: ["type"]` to see whether one sub-tx type dominates
the group. This is only useful if you intend to propose a `subtxType` rule.

### Analysis strategy
Reason about which combinations make the best rules:
1. **Coverage** — each rule should claim a meaningful share of its group.
2. **Discriminating filter (when useful, not required)** — the four key fields (wallet +
   assetKey + platform + direction) plus `fees` fully define most rules. Add an optional
   narrowing filter (methodIds, amount bounds, counterparty, or `subtxType`) only when it
   sharpens a heterogeneous group — many good rules use none. `subtxType` in particular is
   optional; don't add it reflexively.
3. **Interval**: DAY for high-frequency groups (more than ~500 sub-txs), MONTH otherwise.
4. **Existing rules**: skip (account, assetKey, direction) tuples already covered by an
   Active/Pending rule. **Never judge an existing rule by its current match count alone**:
   a running rule has already rolled up its pool, so only the few recent, unprocessed
   (non-rollup) sub-txs still match, and a hard-working rule looks idle. To see what it
   actually did, count the rollups it produced:
   `subTransaction(type_In: ["rollup","rollup_fee"], typeId: "<rule_id>")`. Treat a rule as
   ineffective only if it has produced almost nothing **and** matches almost nothing now.
5. **Overlap (soft)** — two rules on the same wallet + assetKey + platform + direction with
   non-disjoint filters can claim the same sub-txs. This is not fatal: the engine processes
   rules deterministically by id (PK), so a shared sub-tx is always claimed by the same
   rule. Prefer non-overlapping rules, but overlap is a note, not a blocker.

For each candidate, note WHY this combination was chosen.
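
The interval and existing-rule heuristics above reduce to two small checks. This is a sketch
with hypothetical function names; the `near_zero` cutoff is passed in by the caller, since no
exact number is prescribed.

```python
DAILY_THRESHOLD = 500  # approximate cutoff for a high-frequency group


def choose_interval(sub_tx_count: int) -> str:
    """Hypothetical helper: DAY for high-frequency groups, MONTH otherwise."""
    return "DAY" if sub_tx_count > DAILY_THRESHOLD else "MONTH"


def is_ineffective(rollups_produced: int, matching_now: int, near_zero: int) -> bool:
    """Hypothetical helper: BOTH counts must be near zero.

    A low live match count alone is expected for a rule that is doing its job.
    """
    return rollups_produced <= near_zero and matching_now <= near_zero
```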

---

## Step 2.5 — Validate candidates (MANDATORY quality gate)

You now hold N candidate rule objects (from Step 2) in context. **Invoke the
`tres-rollup-review` skill** (via the Skill tool) **once**. This loads the review checks
into your *own* context: it is not a separate agent and takes no arguments, because the
candidates are already here. Then follow those instructions for your candidates **one at a
time**: run the review's Check 1 (one `subTransactionRollupRulePreview` call), Check 2, and
Check 3, and record a verdict (PASS / DROP / FIX) with the exact sub-tx and parent-tx
counts. So 10 candidates → 10 preview calls → 10 verdicts.

Act on the results:
- **DROP** any candidate that matches **0 sub-txs** (the rule would do nothing).
- **FIX** config problems (inverted dates, `minAmount` > `maxAmount`, an identifier on the
  wrong direction, mutually exclusive identifier/prefix pairs, a malformed `cutoffTime`).
- **Note** any overlap with another candidate or an Active/Pending rule in the report —
  overlap is informational (the engine resolves it deterministically by id), so only adjust
  if the user prefers cleaner separation; do not drop on overlap alone.

Candidates marked DROP, or marked FIX and still unresolved, do not proceed to Step 3. This
gate keeps suggestion quality high; do not skip it.
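
The gate's decision logic could be sketched as follows. The actual checks live in
`tres-rollup-review`; the field names `subTxCount`, `configProblems`, and `overlaps` are
hypothetical stand-ins for what you record per candidate.

```python
def verdict(review: dict) -> str:
    """Hypothetical helper: PASS / DROP / FIX for one reviewed candidate."""
    if review["subTxCount"] == 0:
        return "DROP"  # any candidate that matches 0 sub-txs is dropped
    if review["configProblems"]:
        return "FIX"
    return "PASS"  # review["overlaps"] is reported but never changes the verdict


# Sample data, not real preview output.
reviews = [
    {"name": "a", "subTxCount": 1240, "configProblems": [], "overlaps": ["b"]},
    {"name": "b", "subTxCount": 0, "configProblems": [], "overlaps": []},
    {"name": "c", "subTxCount": 0, "configProblems": ["min>max"], "overlaps": []},
]
to_step_3 = [r["name"] for r in reviews if verdict(r) == "PASS"]
```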

---

## Naming rollup rules

Every proposed rule needs a clear, consistent `name`. Decide it like this:

1. **Match the org's existing convention first.** From the Active/Pending rule names you
   fetched in Step 1b, infer the org's pattern — separator, field order, casing, how they
   denote direction/fees/interval — and name new rules the same way so they sit naturally
   alongside the existing ones.
2. **If there's no clear existing pattern, default to:**
   `<wallet name> - <asset symbol> - <direction> <fees label>` and append ` (<interval>)`,
   where the fees label maps:
   - `fees: ONLY` → `fees` (e.g. "gas fees")
   - `fees: INCLUDE` → `include fees`
   - `fees: EXCLUDE` → `exclude fees`
   Example: `EVM Exec Wallet 1 - ETH - outflow fees (monthly)`. When a single
   discriminating filter defines the rule (e.g. a known method), fold it into the name
   (e.g. `… - LP exits (daily)`).

Keep names human-readable and unique within the proposal set. Use the same name in the HTML
report, the proposal table, and the `name` field of the create mutation.
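
The default pattern can be written as a small formatter. `default_rule_name` is a
hypothetical helper.

```python
FEES_LABEL = {"ONLY": "fees", "INCLUDE": "include fees", "EXCLUDE": "exclude fees"}
INTERVAL_LABEL = {"DAY": "daily", "MONTH": "monthly"}


def default_rule_name(wallet, symbol, direction, fees, interval):
    """Hypothetical helper: fallback name when the org has no clear convention."""
    tail = f"{direction.lower()} {FEES_LABEL[fees]}"
    return f"{wallet} - {symbol} - {tail} ({INTERVAL_LABEL[interval]})"


name = default_rule_name("EVM Exec Wallet 1", "ETH", "OUTFLOW", "ONLY", "MONTH")
```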

---

## Step 3 — Present Results

### 3a. HTML proposal report
Write a standalone `.html` file to the working directory (e.g.
`rollup-rules-proposal.html`) and tell the user the path so they can open it. Use the
template and patterns in `references/proposal-html-template.html` **verbatim** — copy the
CSS and skeleton as-is, only replacing the `<!-- PLACEHOLDER -->` comments with actual data
rows. Do NOT regenerate the CSS or layout. That reference file documents the summary cards,
the proposed-rules table, the skipped table, the per-candidate **"Preview matched txs"**
ledger link, the impact badges, and the hash/address display rule. **Keep the HTML compact**
(target under 4000 tokens of body).

Key content rules from that reference, called out here because they matter:
- The Volume column is **always** `Volume (sub-tx / tx)` and values are **always** prefixed
  with `~` (e.g. `~1,240 / ~310`) — the values are the rollup_review-validated sub-tx and
  distinct parent-tx counts, and `~` sets the expectation that the Preview link's ledger
  filters can't express every rule filter exactly.
- Impact badges: **high volume is a GOOD result, never an alarm** — green HIGH / indigo
  MEDIUM / grey LOW. Red is reserved for actual problems (the 🟢/🟡/🔴 validation status),
  never for impact.
- Skipped table: include candidates the rollup_review gate dropped (e.g. "0 matching
  sub-txs", "overlaps rule #38211").

### 3b. Proposal task table
Present a **numbered markdown table** in chat — one row per proposed rule — so the user can
approve by number. Columns: `#`, Rule Name, Wallet (id), Asset / Platform, Direction,
Filter, Volume (sub-tx / tx), Interval, Validated Impact. Priority hint: HIGH for >1000
sub-txs, MEDIUM for 200–1000, LOW for <200.
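
A minimal sketch of the Volume cell and the priority thresholds; both function names are
hypothetical.

```python
def volume_cell(sub_tx: int, parent_tx: int) -> str:
    """Hypothetical helper: format both counts with `~` and thousands separators."""
    return f"~{sub_tx:,} / ~{parent_tx:,}"


def priority(sub_tx: int) -> str:
    """Hypothetical helper: 200 and 1000 both fall in the MEDIUM band."""
    if sub_tx > 1000:
        return "HIGH"
    if sub_tx >= 200:
        return "MEDIUM"
    return "LOW"
```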

---

## Step 4 — User Review

Ask the user:
> "I've proposed X rollup rules (all validated against real transactions). Review the
> report and table above. You can:
> - **Approve all**: I'll create all proposed rules
> - **Approve specific rules**: tell me which numbers
> - **Provide feedback**: tell me what to adjust and I'll re-analyze
> - **Cancel**: no rules will be created"

Wait for the user's response before proceeding. **Never create a rule without explicit
confirmation.**

---

## Step 5 — Create Rules

For approved rules, run the `createSubTransactionRollupRules` mutation via the MCP `execute`
tool (it accepts a batch and returns per-rule results with validation issues):

```graphql
mutation CreateRollupRules($rules: [RollupRuleCreationRequest]!) {
  createSubTransactionRollupRules(rules: $rules) {
    results {
      rollupRuleId
      validationIssues { blocking type message }
    }
  }
}
```

Each entry in `$rules` (all camelCase):
```json
{
  "name": "ETH outflow gas — wallet-1 (daily)",
  "interval": "DAY",
  "createdBy": "AI",
  "rule": {
    "internalAccountId": 123,
    "assetId": "ethereum_native",
    "platform": "ETHEREUM",
    "balanceFactor": "OUTFLOW",
    "fees": "ONLY",
    "methodIds": ["0x573ade81"]
  }
}
```

- **Always set `createdBy: "AI"`** so the rule is attributed to AI in the audit trail.
- **Omit `startDate` / `endDate`** unless the user wants the rule bounded — omitting them
  makes the rule open-ended.
- **Only include optional filter fields the user/analysis actually set** — do NOT send
  `null` for unused optional fields, just omit them from the `rule` object.
- Prefer **creating new rules**. Editing an existing PENDING rule (via top-level
  `ruleId: <id>`) is supported, but pending rules may be auto-approved after a delay, so an
  in-place edit can race with activation — only edit pending when the user explicitly asks.
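
These conventions can be applied in one place when assembling `$rules`. A minimal sketch;
`build_request` is a hypothetical helper and the values are sample data.

```python
def build_request(name, interval, rule, start_date=None, end_date=None):
    """Hypothetical helper: one `$rules` entry with unset fields omitted, never null."""
    request = {
        "name": name,
        "interval": interval,
        "createdBy": "AI",
        # `is not None` keeps meaningful falsy values such as 0 and False.
        "rule": {k: v for k, v in rule.items() if v is not None},
        "startDate": start_date,
        "endDate": end_date,
    }
    return {k: v for k, v in request.items() if v is not None}


entry = build_request("wallet-1 - ETH - outflow fees (daily)", "DAY", {
    "internalAccountId": 123,
    "assetId": "ethereum_native",
    "platform": "ETHEREUM",
    "balanceFactor": "OUTFLOW",
    "fees": "ONLY",
    "subtxType": None,  # dropped from the payload
})
variables = {"rules": [entry]}
```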

**Enum values (unquoted when written inline in the query; plain JSON strings when passed
through variables such as `$rules`):**
- `interval`: `DAY` or `MONTH`
- `platform`: UPPERCASE — `ETHEREUM`, `BASE`, `SOLANA`, `BITCOIN`, …
- `balanceFactor`: `INFLOW` (incoming, +1) or `OUTFLOW` (outgoing, -1)
- `fees`: `INCLUDE` (txs + their fees), `EXCLUDE` (txs without fees), `ONLY` (only the fee
  sub-txs — selects GAS **and** FEE). For a gas/fee rollup use `fees: ONLY` **by itself**;
  do NOT also set `subtxType: GAS/FEE` — `ONLY` already covers them, and adding
  `subtxType: GAS` is redundant and wrongly drops the FEE sub-txs.
- `subtxType`: a `FinancialAction` enum or null — e.g. `REWARD`, `NATIVE_TRANSFER`,
  `TOKEN_TRANSFER`. Leave null for gas/fee rollups (use `fees: ONLY` instead).
- `createdBy`: `AI`

**Platform casing:** lowercase in query *filters* (`subTransaction(asset_In: [...])`,
`asset(platform: "ethereum")`); UPPERCASE enum in *mutation* inputs (`rule.platform:
ETHEREUM`). Query return values are UPPERCASE too.

**Validation rules the server enforces (never propose a rule that breaks these):**
- `senderIdentifier` is only valid on **INFLOW** rules; `recipientIdentifier` only on
  **OUTFLOW** rules (your wallet is always the sender on an outflow and the recipient on an
  inflow).
- `senderIdentifier` and `originalSenderPrefix` are mutually exclusive, as are
  `recipientIdentifier` and `originalRecipientPrefix`.
- `startDate` must be before `endDate`.
- An identical rule (same `rule` JSON) cannot already exist for the org.
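
A local pre-check can catch most of these before the mutation runs. This is a sketch, not
the server's logic: `precheck` is hypothetical, it assumes both dates use the same ISO 8601
format, and its duplicate test is plain dict equality, which may differ from the server's.

```python
EXCLUSIVE_PAIRS = [
    ("senderIdentifier", "originalSenderPrefix"),
    ("recipientIdentifier", "originalRecipientPrefix"),
]


def precheck(request: dict, existing_rules: list[dict]) -> list[str]:
    """Hypothetical helper: return the problems found (empty list means none)."""
    rule, problems = request["rule"], []
    if "senderIdentifier" in rule and rule["balanceFactor"] != "INFLOW":
        problems.append("senderIdentifier requires INFLOW")
    if "recipientIdentifier" in rule and rule["balanceFactor"] != "OUTFLOW":
        problems.append("recipientIdentifier requires OUTFLOW")
    for first, second in EXCLUSIVE_PAIRS:
        if first in rule and second in rule:
            problems.append(f"{first} and {second} are mutually exclusive")
    start, end = request.get("startDate"), request.get("endDate")
    # ASSUMPTION: same-format ISO 8601 strings, which sort chronologically.
    if start and end and start >= end:
        problems.append("startDate must be before endDate")
    # ASSUMPTION: existing_rules were already converted to camelCase.
    if rule in existing_rules:
        problems.append("identical rule already exists")
    return problems
```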

The mutation also re-checks matching transactions and overlaps and returns those as
`validationIssues` — the rollup_review gate should have caught them already, but the server
is the final authority.

### Resolving `assetId` and `internalAccountId`
- `internalAccountId` (integer): from the Step 1 wallet inventory.
- `assetId` is the asset **key** = `"<platform_lowercase>_<identifier>"`. Native tokens:
  `ethereum_native`, `base_native`, `solana_native`. ERC-20:
  `ethereum_0xa0b86991c6218b36c1d19d4a2e9eb0ce3606eb48` (USDC). Step 2a already returns keys
  in the groupKey; otherwise look them up:
```graphql
query AssetKeys {
  asset(key_In: ["ethereum_native"]) {
    results { key identifier platform symbol name parentPlatform }
  }
}
```
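
If you need to assemble a key to look up, the format above can be sketched as follows.
`asset_key` is a hypothetical helper; confirm the result with the lookup query rather than
trusting a constructed key.

```python
def asset_key(platform: str, identifier: str = "native") -> str:
    """Hypothetical helper: "<platform_lowercase>_<identifier>"."""
    # Only the platform is lowercased; the identifier is passed through unchanged
    # because addresses on some chains (e.g. Solana) are case-sensitive.
    return f"{platform.lower()}_{identifier}"


usdc_key = asset_key("ETHEREUM", "0xa0b86991c6218b36c1d19d4a2e9eb0ce3606eb48")
```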

---

## Step 6 — Report Outcomes

For each per-rule result in the batch response, color-code the outcome so the user sees
status at a glance — **🟢 green** = created with no issues, **🟡 yellow** = created with
non-blocking validation issues, **🔴 red** = blocked / not created:
- `rollupRuleId` present, no `validationIssues` → 🟢 created
- `rollupRuleId` present with only non-blocking `validationIssues` → 🟡 created, issue noted
- any `validationIssues` with `blocking: true` (no `rollupRuleId`) → 🔴 FAILED, quote the
  `message`
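
The three cases above map onto one function. A minimal sketch; `classify` is hypothetical,
and treating a missing `rollupRuleId` as red even without a blocking issue is an assumption.

```python
def classify(result: dict) -> tuple[str, list[str]]:
    """Hypothetical helper: status icon plus the messages to show for one result."""
    issues = result.get("validationIssues") or []  # tolerate null or a missing field
    blocking = [i["message"] for i in issues if i["blocking"]]
    # ASSUMPTION: no rollupRuleId means the rule was not created.
    if blocking or result.get("rollupRuleId") is None:
        return "🔴", blocking
    if issues:
        return "🟡", [i["message"] for i in issues]
    return "🟢", []
```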

Created rules start in `PENDING` status and activate on the next processing cycle. Use the
same 🟢/🟡/🔴 coding in the Step 3 report when surfacing the rollup_review validation
outcome per proposed rule.

---

## A. List existing rollup rules

When the user just wants to see current rules:

```graphql
query ListRollupRules($limit: Int, $offset: Int, $status_In: [String]) {
  subTransactionRollupRule(limit: $limit, offset: $offset, status_In: $status_In) {
    totalCount
    results { id name interval startDate endDate nextActivationDate status rule }
  }
}
```
Variables: `{"limit": 50, "offset": 0}` (add `status_In: ["Active"]` etc. to filter;
status is title-case). Present as a numbered markdown table: Name, ID, Status, Interval,
Date range (or "indefinite"), and the key rule filters (wallet, asset, direction, fees, any
optional filter). Paginate if `totalCount > 50`.
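
Pagination here is a `limit` / `offset` loop. In this sketch `run_query` is a hypothetical
stand-in for an `execute` call that returns the `subTransactionRollupRule` object, and
`fake_query` is a local stub.

```python
def fetch_all_rules(run_query, limit: int = 50) -> list:
    """Hypothetical helper: request pages until offset reaches totalCount."""
    rules, offset = [], 0
    while True:
        page = run_query({"limit": limit, "offset": offset})
        rules.extend(page["results"])
        offset += limit
        if offset >= page["totalCount"]:
            return rules


def fake_query(variables: dict) -> dict:
    """Stub standing in for the MCP call: 120 sample rules."""
    rows = [{"id": i} for i in range(120)]
    start = variables["offset"]
    return {"totalCount": len(rows), "results": rows[start:start + variables["limit"]]}


all_rules = fetch_all_rules(fake_query)
```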

---

## C. Delete rollup rules

Only **PENDING** rules can be deleted via the API. Active rules require TRES support.

First list the rules (Section A) so the user can identify which to delete, then confirm the
rule ID(s) before deleting.

```graphql
mutation DeleteRollupRules($ruleIds: [Int]!) {
  deleteSubTransactionRollupRules(ruleIds: $ruleIds) {
    results { deletedIds failures { ruleId reason } }
  }
}
```
Report `deletedIds` (succeeded) and `failures` (with reasons — typically the rule is
already active).
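
Since only PENDING rules are deletable, it may help to split the requested IDs before asking
for confirmation. A minimal sketch; `split_deletable` is a hypothetical helper that works on
the Section A listing.

```python
def split_deletable(listed: list[dict], requested_ids: list[int]) -> tuple[list, list]:
    """Hypothetical helper: (IDs to send as `ruleIds`, IDs the API cannot delete)."""
    status_by_id = {int(r["id"]): r["status"].lower() for r in listed}
    deletable, blocked = [], []
    for rule_id in requested_ids:
        # Unknown IDs and non-pending rules both go to the blocked list.
        target = deletable if status_by_id.get(rule_id) == "pending" else blocked
        target.append(rule_id)
    return deletable, blocked
```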

---

## Rule Field Reference (RollupRule)

**Required:** `internalAccountId` (int), `assetId` (asset key), `platform` (enum),
`balanceFactor` (INFLOW/OUTFLOW), `fees` (INCLUDE/EXCLUDE/ONLY).

**Optional (have safe defaults — only set when needed):** `senderIdentifier`,
`recipientIdentifier`, `originalSenderPrefix`, `originalRecipientPrefix`, `methodIds`
(list), `maxAmount`, `minAmount`, `excludeFiat` (default false), `excludeInternal` (default
false), `subtxType` (FinancialAction), `bufferInDays` (default 0; days to wait for
late-arriving txs), `cutoffTime` ("HH:MM"), `rollupInternalTransfersOnly` (default false;
when true, only internal transfers are rolled up and the rollup is paired with its inflow —
the system also sets `mergeWithInflowTx` and `runInternalTransferClassificationOnRollups`).

**Top-level request fields:** `name` (required), `interval` (required), `rule` (required),
`startDate` (optional), `endDate` (optional), `ruleId` (optional — edit a pending rule),
`createdBy` (set `AI`).

**FinancialAction enum values (for `subtxType`):** TRACE_TRANSFER, TOKEN_TRANSFER,
NATIVE_TRANSFER, DELEGATION, UNDELEGATION, VEST, UNVEST, VALIDATOR_CREATION, REWARD,
COMMISSION, GAS, FEE, EXCHANGE_WITHDRAWAL, EXCHANGE_DEPOSIT, EXCHANGE_TRANSFER,
EXCHANGE_BUY, EXCHANGE_SELL, EXCHANGE_LOAN, EXCHANGE_SETTLEMENT, REBATE, FIAT_TRANSFER,
BURNED, ROLLUP, ROLLUP_FEE, PLUG, GROUP, FUNDING, INTEREST, TRANSFER_DELEGATION_REWARD,
REEVALUATION, PAYMENT, BANK_DEPOSIT, BANK_WITHDRAWAL, MINING_REWARD.

---

## Rules

- **KEEP CONTEXT SMALL** — use aggregations, never fetch full result sets.
- **Run discovery queries in parallel** where possible.
- **ALWAYS run the Step 2.5 rollup_review gate** before presenting.
- **ALWAYS produce both the HTML report AND the proposal table** after analysis.
- **Explain your reasoning** for each proposed rule.
- **Always confirm before creating** — present the full proposal and wait for explicit
  approval before calling the create mutation.
- **Provide a brief conversational summary** after presenting the report.
- **Incorporate user clustering guidance** when choosing dimensions.

---

## Limitations — not available via MCP

1. **Editing active rules**: an active rule cannot be edited; create a new rule instead
   (PENDING rules can be edited via `ruleId`, or deleted and recreated).
2. **Activating/deactivating rules** — managed by the backend processing pipeline, not
   directly controllable via API.
3. **Viewing rollup breakdown** — the detailed breakdown of which raw transactions were
   aggregated is in the Rollup Breakdown report in the TRES dashboard.
4. **Active rule deletion** — only PENDING rules can be deleted via the API; direct the
   user to TRES support for active rules.
