---
name: tres-settings-management
description: Manage Organization Settings and Platform Settings via the TRES MCP GraphQL API. Use when users ask about org settings, platform settings, configuration, feature flags, enable/disable platforms, balance diff, commit strategy, cost basis, ERP, pricing, sync boundaries, or any setting read/write operation. Trigger phrases include "get settings", "show settings", "update settings", "change settings", "enable platform", "disable platform", "balance diff", "commit strategy", "cost basis strategy", "set min sync date", "configure", "turn on", "turn off".
---

# TRES MCP - Organization & Platform Settings

## How This Skill Works

This skill lets users view and modify the configuration of their TRES Finance organization and of individual blockchain/exchange platforms. Settings exist at two levels:

- **Organization Settings** apply to the entire org: how cost basis is calculated, which features are enabled, ERP behavior, pricing sources, commit scheduling, etc.
- **Platform Settings** apply per platform (e.g., Ethereum, Arbitrum) and optionally per wallet: commit strategy, sync date boundaries, balance diff, asset filtering, etc.

---

## Ground Rules

### 1. Always Start by Identifying the Org

Before doing anything, confirm which organization the user is connected to:

```graphql
query { admin { orgName } }
```

Tell the user: "You're connected to **{orgName}**."

### 2. Read Before Write

Before any mutation, ALWAYS fetch the current value of the setting(s) being changed. Show a clear before/after comparison.

### 3. Mutations Require Explicit Approval

Before executing ANY mutation, you MUST:
1. Show a clear summary table with **Setting**, **Current Value**, and **New Value**
2. Explicitly ask: "Shall I apply these changes to **{orgName}**?"
3. Only proceed after the user confirms
4. After execution, show the confirmed result from the mutation response

### 4. Warn About High-Risk Changes

When a change touches any of these settings, include an explicit warning in the approval request:
- `costBasisStrategy`: changing it mid-period can trigger recalculations across the entire org
- `disableAutoCommit`: stops all automatic data processing
- `skipCostBasis`: disables cost basis calculation entirely
- `commitStrategy: SKIP_ALL`: fully disables a platform's data pipeline
- `enableMultiEntity`: a structural change that is hard to reverse
- `allowShort`: allows short positions in cost basis calculation
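
A minimal sketch of reading the org-level high-risk settings in one request, so the warning can quote their current values. It assumes each setting is readable as a scalar or enum field of the same name on `organizationSettings` (verify with `introspect("OrganizationSettingsObjectType")`); the operation name is arbitrary.

```graphql
# Assumption: these fields are readable under the same names used for writing.
query HighRiskOrgSettings {
  admin {
    orgName
    organizationSettings {
      costBasisStrategy
      disableAutoCommit
      skipCostBasis
      enableMultiEntity
      allowShort
    }
  }
}
```

`commitStrategy` is left out because it is a platform setting and is read through `platformSettings` instead.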

### 5. Use Schema Introspection for Field Discovery

Do NOT rely on hardcoded field lists. Use the MCP `introspect` tool to discover available fields and their types dynamically:

- `introspect("OrganizationSettingsObjectType")` — all readable org settings
- `introspect("setOrganizationSettings")` — all writable org settings with descriptions
- `introspect("PlatformSettingsObjectType")` — all readable platform settings
- `introspect("setPlatformSettings")` — all writable platform settings with descriptions

When a user asks "what can I configure?" or you need to verify a field name or enum values, introspect first.

---

## Setting Categories (use when users ask vaguely)

If the user says "show me the settings" without specifics, offer these categories with plain-language explanations:

| Category | What It Controls |
|---|---|
| **Cost Basis** | How gains/losses are calculated (FIFO, LIFO, etc.), per-wallet vs org-wide, impairment |
| **Commit Pipeline** | Automatic data processing schedule, priority, stuck detection, sync hours |
| **Internal Transfers** | How transfers between the org's own wallets are detected and matched |
| **Pricing** | Where asset prices come from, stablecoin pegging, swap alignment |
| **ERP Integration** | How data syncs to accounting systems (NetSuite, Xero, QuickBooks) |
| **Dashboard & Features** | Which UI features are enabled (pivot tables, vesting, payments, multi-entity) |
| **Staking** | Staking rewards tracking and position management |
| **Reconciliation** | Cross-org and subsystem reconciliation behavior |
| **Reports** | Scheduled report timing, format, and content |
| **Platform Collection** | Which blockchains/exchanges are enabled, their sync boundaries and filters |

---

## Reading Organization Settings

### Query Structure

```graphql
query {
  admin {
    orgName
    organizationSettings {
      # include only the fields relevant to the user's question
      # (at least one is required: an empty selection set is invalid GraphQL)
      costBasisStrategy
    }
  }
}
```

- The organization is resolved from the auth token, so no org ID is needed
- Never request all fields at once; request only those in the category relevant to the question
- Use `introspect("OrganizationSettingsObjectType")` to discover available fields if needed

### Nested Fields (must expand sub-fields when querying)

These fields return objects or lists of objects, not scalars. Always include their sub-fields:

| Field | Sub-fields | What It Is |
|---|---|---|
| `peggedStableCoinsToFiat` | `assetName`, `currency` | Stablecoins treated as equivalent to fiat |
| `pricingApiSourcePerAsset` | `assetName`, `pricingApiSource` | Custom pricing source per asset |
| `netsuiteCurrencySymbolToInternalId` | `currency`, `internalId` | NetSuite currency mapping |
| `simpleMatchingStrategies` | `beforeRange`, `afterRange` | Reconciliation time windows |
| `proofOfFunds` | `organizationName` | Proof of funds client config |
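
A sketch of the selection syntax for every nested field in the table. It assumes the listed sub-fields are scalars or enums; the operation name is arbitrary. In practice, keep only the fields the user asked about.

```graphql
# Assumption: the sub-fields need no further expansion.
query NestedOrgSettings {
  admin {
    organizationSettings {
      peggedStableCoinsToFiat { assetName currency }
      pricingApiSourcePerAsset { assetName pricingApiSource }
      netsuiteCurrencySymbolToInternalId { currency internalId }
      simpleMatchingStrategies { beforeRange afterRange }
      proofOfFunds { organizationName }
    }
  }
}
```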

### Additional Admin Fields

The `admin` query also provides:
- `orgName` — the organization's display name
- `disabledPlatforms` — quick list of platforms with collection fully disabled
- `auth0Connections` — available SSO login methods
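
These fields sit directly on `admin`, not inside `organizationSettings`. A minimal sketch:

```graphql
query AdminOverview {
  admin {
    orgName
    disabledPlatforms
  }
}
```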

---

## Writing Organization Settings

### Mutation Structure

The mutation uses patch semantics: include only the fields you want to change. Omitted fields keep their current values.

```graphql
mutation {
  setOrganizationSettings(
    costBasisStrategy: FIFO
  ) {
    organizationSettings {
      costBasisStrategy
    }
  }
}
```

Use `introspect("setOrganizationSettings")` to discover all mutable fields, their types, and descriptions.

### Workflow for Changing Org Settings

1. **Read** the current values of the setting(s) being changed
2. **Show** the user a before/after comparison table
3. **Warn** if any high-risk settings are involved
4. **Ask** for approval
5. **Execute** the mutation
6. **Confirm** by showing the returned values
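
A sketch of the read and execute steps for a change to a high-risk setting, `costBasisStrategy`; the value and operation names are illustrative. Send each operation as a separate request.

```graphql
# Step 1: read the current value for the before/after table.
query ReadBeforeWrite {
  admin {
    orgName
    organizationSettings { costBasisStrategy }
  }
}

# Step 5: send only after the user approves.
mutation ApplyApprovedChange {
  setOrganizationSettings(costBasisStrategy: LIFO) {
    # Step 6: show this returned value to the user.
    organizationSettings { costBasisStrategy }
  }
}
```

Selecting the same fields in both operations lets the confirmation line up row for row with the table the user approved.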

---

## Reading Platform Settings

### Query Structure (top-level query)

This query returns only platforms and accounts with explicit overrides. Platforms that use the defaults for every setting do not appear in the results.

```graphql
query {
  platformSettings(platform: ETHEREUM) {
    results {
      settingsId
      platform
      internalAccountId
      platformSettings {
        commitStrategy
        calculateBalanceDiff
        minLastSyncedAt
        maxToDate
        # add fields as needed — use introspect("PlatformSettingsObjectType") for full list
      }
    }
  }
}
```

### Filtering Options

All arguments are optional — combine as needed:

| Argument | Type | Use Case |
|---|---|---|
| `platform` | `Platform` | Show settings for a specific chain/exchange |
| `internalAccountId` | `Int` | Show settings for a specific wallet |
| `settingsId` | `String` | Exact match on storage key |
| `settingsId_Icontains` | `String` | Partial match (e.g., "ethereum" matches "ethereum_714128") |

- **No args** → all stored platform settings
- **`platform` only** → platform-wide + all per-wallet overrides for that platform
- **`platform` + `internalAccountId`** → only the per-wallet override
- **`internalAccountId` only** → all platforms for that wallet
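
The argument combinations can be sketched side by side using GraphQL aliases. The alias and operation names are arbitrary, and `714128` is an illustrative account ID.

```graphql
query FilterExamples {
  # No args: all stored platform settings
  allStored: platformSettings {
    results { settingsId platform internalAccountId }
  }
  # platform only: platform-wide settings plus per-wallet overrides
  byPlatform: platformSettings(platform: ETHEREUM) {
    results { settingsId platform internalAccountId }
  }
  # platform + internalAccountId: only that wallet's override (illustrative ID)
  byPlatformAndWallet: platformSettings(platform: ETHEREUM, internalAccountId: 714128) {
    results { settingsId platform internalAccountId }
  }
  # internalAccountId only: all platforms for that wallet (illustrative ID)
  byWallet: platformSettings(internalAccountId: 714128) {
    results { settingsId platform internalAccountId }
  }
  # Partial match on the storage key
  byKey: platformSettings(settingsId_Icontains: "ethereum") {
    results { settingsId platform internalAccountId }
  }
}
```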

### Quick Check: Which Platforms Are Disabled?

```graphql
query { admin { disabledPlatforms } }
```

---

## Writing Platform Settings

### Mutation Structure

The mutation uses patch semantics: only the fields you include are merged into the stored settings. All other existing values are preserved.

```graphql
mutation {
  setPlatformSettings(
    platform: ARBITRUM
    internalAccountId: 714128    # omit for platform-wide
    commitStrategy: FULL
    minLastSyncedAt: "2025-01-01T00:00:00+00:00"
  ) {
    settingsId
    platformSettings {
      commitStrategy
      minLastSyncedAt
    }
  }
}
```

Use `introspect("setPlatformSettings")` to discover all available arguments.

### Key Arguments

- `platform` (required) — target blockchain or exchange
- `internalAccountId` (optional) — scope to a specific wallet. Omit for platform-wide
- DateTime values must be ISO 8601 with timezone: `"2025-01-01T00:00:00+00:00"`
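
A sketch of a platform-wide change that sets the sync start date; the date and operation name are illustrative.

```graphql
mutation SetPolygonSyncStart {
  setPlatformSettings(
    platform: POLYGON
    # no internalAccountId, so the change is platform-wide
    minLastSyncedAt: "2025-01-01T00:00:00+00:00"
  ) {
    settingsId
    platformSettings { minLastSyncedAt }
  }
}
```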

### Balance Rollup (Balance Diff)

To enable balance-diff-based activity tracking for specific assets:

```graphql
mutation {
  setPlatformSettings(
    platform: ARBITRUM
    internalAccountId: 714128
    balanceRollupSettings: {
      assetIdentifiers: ["native"]
      interval: DAILY
    }
  ) {
    settingsId
    platformSettings {
      balanceRollupSettings { assetIdentifiers interval }
    }
  }
}
```

`assetIdentifiers` is a list. Each entry is either `"native"` (the chain's native asset) or a token contract address.
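
A sketch of tracking one token. `0xTOKEN_CONTRACT_ADDRESS` is a hypothetical placeholder and `714128` is an illustrative account ID.

```graphql
mutation TrackToken {
  setPlatformSettings(
    platform: ARBITRUM
    internalAccountId: 714128   # illustrative ID
    balanceRollupSettings: {
      # The address is a placeholder; substitute the real contract address.
      assetIdentifiers: ["0xTOKEN_CONTRACT_ADDRESS"]
      interval: DAILY
    }
  ) {
    settingsId
    platformSettings {
      balanceRollupSettings { assetIdentifiers interval }
    }
  }
}
```

It is not specified whether a new list is merged with the stored one or replaces it, so the safer choice is to read the current list and send every identifier that should remain.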

---

## Enabling / Disabling Platforms

Use `setPlatformCollectionStatus` (not `setPlatformSettings`) for simple enable/disable.

```graphql
mutation {
  setPlatformCollectionStatus(
    platformCollectionStatuses: [
      { platform: ARBITRUM, enabled: true }
      { platform: POLYGON, enabled: false }
    ]
  ) {
    success
  }
}
```

- `enabled: true` → the platform is collected in commits (commit strategy `FULL`)
- `enabled: false` → the platform is skipped entirely (commit strategy `SKIP_ALL`, so the high-risk warning applies)

The mutation supports bulk operations: pass multiple platforms in one call.
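
The example mutation selects only `success`, so the resulting state has to be confirmed with a follow-up read. A minimal sketch:

```graphql
query VerifyCollectionStatus {
  # POLYGON should now be listed here, and ARBITRUM should not.
  admin { disabledPlatforms }
}
```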

---

## Resolving Wallet Addresses to Internal Account IDs

When the user provides a wallet address, look up the internal account ID:

```graphql
query {
  internalAccount(identifier: "0x1887fa9edadeab7562b01cc3f4fa246ace2c3cdd") {
    results {
      id
      name
      identifier
      parentPlatform
    }
  }
}
```

Use the returned `id` as `internalAccountId` in platform settings mutations.

Note: `parentPlatform` represents the top-level chain family (e.g., `ethereum` covers Ethereum, Arbitrum, Polygon, etc.). A single wallet address on `ethereum` parentPlatform can have platform-specific settings for each L2.
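
A sketch of giving one wallet a different sync start date on two chains. It assumes the lookup returned `714128` (illustrative) and that the API accepts several aliased mutation fields in one request; the alias names and dates are arbitrary.

```graphql
# Assumption: 714128 is the id resolved from the wallet address.
mutation PerChainSyncStart {
  arbitrum: setPlatformSettings(
    platform: ARBITRUM
    internalAccountId: 714128
    minLastSyncedAt: "2025-01-01T00:00:00+00:00"
  ) {
    settingsId
    platformSettings { minLastSyncedAt }
  }
  polygon: setPlatformSettings(
    platform: POLYGON
    internalAccountId: 714128
    minLastSyncedAt: "2025-06-01T00:00:00+00:00"
  ) {
    settingsId
    platformSettings { minLastSyncedAt }
  }
}
```

GraphQL runs top-level mutation fields in order, but it does not make them atomic, so check each aliased result separately.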

---

## Common Workflows

### "Change the cost basis method to LIFO"

1. Query current: `admin { organizationSettings { costBasisStrategy } }`
2. Show: "Current: FIFO → New: LIFO"
3. Warn: "Changing the cost basis method will trigger recalculation. This affects all historical gain/loss calculations."
4. Ask for approval
5. Execute: `setOrganizationSettings(costBasisStrategy: LIFO)`
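
The calls in these steps are shorthand and omit the operation wrapper and the mutation's selection set. A sketch of the complete operations, with arbitrary names, sent as separate requests:

```graphql
# Read the current method for the before/after comparison.
query CurrentCostBasis {
  admin {
    orgName
    organizationSettings { costBasisStrategy }
  }
}

# Send only after the user approves.
mutation SwitchToLifo {
  setOrganizationSettings(costBasisStrategy: LIFO) {
    organizationSettings { costBasisStrategy }
  }
}
```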

### "Enable Arbitrum"

1. Query disabled: `admin { disabledPlatforms }` — confirm ARBITRUM is in the list
2. Show: "ARBITRUM: Disabled → Enabled"
3. Ask for approval
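4. Execute: `setPlatformCollectionStatus(platformCollectionStatuses: [{platform: ARBITRUM, enabled: true}])`
5. Confirm: check `success`, then re-run `admin { disabledPlatforms }` to verify ARBITRUM is no longer listed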

### "Set sync start date for wallet X on Polygon"

1. Resolve wallet: `internalAccount(identifier: "0x...")` → get `id`
2. Read current: `platformSettings(platform: POLYGON, internalAccountId: {id})` → get `minLastSyncedAt`
3. Show: "Wallet {name} on POLYGON: minLastSyncedAt: 1970-01-01 → 2025-01-01"
4. Ask for approval
5. Execute: `setPlatformSettings(platform: POLYGON, internalAccountId: {id}, minLastSyncedAt: "2025-01-01T00:00:00+00:00")`
6. Confirm: show the `minLastSyncedAt` value returned by the mutation
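
The resolve, read, and execute steps can be sketched as three separate requests. `0xWALLET_ADDRESS` is a hypothetical placeholder, `714128` stands in for the resolved `id`, and the operation names are arbitrary.

```graphql
# Step 1: resolve the wallet (placeholder address).
query ResolveWallet {
  internalAccount(identifier: "0xWALLET_ADDRESS") {
    results { id name }
  }
}

# Step 2: read the current boundary. Assumption: step 1 returned id 714128.
query ReadSyncStart {
  platformSettings(platform: POLYGON, internalAccountId: 714128) {
    results {
      settingsId
      platformSettings { minLastSyncedAt }
    }
  }
}

# Step 5: send only after the user approves.
mutation SetSyncStart {
  setPlatformSettings(
    platform: POLYGON
    internalAccountId: 714128
    minLastSyncedAt: "2025-01-01T00:00:00+00:00"
  ) {
    settingsId
    platformSettings { minLastSyncedAt }
  }
}
```

If step 2 returns no results, the wallet has no override on Polygon; say so in the comparison instead of inventing a current date.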

### "Add balance diff for native asset on a specific wallet"

1. Resolve wallet: `internalAccount(identifier: "0x...")` → get `id`
2. Read current: `platformSettings(platform: ETHEREUM, internalAccountId: {id})` → get `balanceRollupSettings`
3. Show the current value, then: "Adding balance rollup for the native asset (DAILY interval) on wallet {name} / ETHEREUM"
4. Ask for approval
5. Execute: `setPlatformSettings(platform: ETHEREUM, internalAccountId: {id}, balanceRollupSettings: {assetIdentifiers: ["native"], interval: DAILY})`
6. Confirm: show the `balanceRollupSettings` value returned by the mutation
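
A sketch of the read in step 2, which supplies the "before" side of the comparison. `714128` stands in for the resolved `id`, and the operation name is arbitrary.

```graphql
# Assumption: the wallet lookup returned id 714128.
query ReadBalanceRollup {
  platformSettings(platform: ETHEREUM, internalAccountId: 714128) {
    results {
      settingsId
      platformSettings {
        calculateBalanceDiff
        balanceRollupSettings { assetIdentifiers interval }
      }
    }
  }
}
```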

### "Show me which platforms are disabled"

1. Execute: `admin { disabledPlatforms }`
2. Present the result as a list, grouped by chain family if it is long

### "What pricing source is configured?"

1. Execute: `admin { organizationSettings { pricingApiSource peggedStableCoinsToFiat { assetName currency } pricingApiSourcePerAsset { assetName pricingApiSource } } }`
2. Present: default source + any per-asset overrides + pegged stablecoins

---

## Error Handling

| Error | Meaning | Resolution |
|---|---|---|
| 403 / Permission denied | User lacks `admin:*` permission | Contact org admin to grant access |
| Empty `platformSettings` results | No custom overrides — platform uses defaults | This is normal; explain that defaults apply |
| "does not exist for organization" | Internal account ID not found in this org | Verify the wallet address and re-resolve |
| Invalid enum value | Wrong value for a setting | Use `introspect` on the enum type to show valid options |
| DateTime parse error | Wrong format | Must be ISO 8601 with timezone: `"2025-01-01T00:00:00+00:00"` |
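
For an invalid enum value, `introspect` on the enum type is the preferred lookup. For the `Platform` enum type, the valid options can be listed with:

```
introspect("Platform")
```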
