---
name: tres-tx-story
description: >
  Analyze a blockchain transaction by its hash using TRES Finance MCP and generate
  a visual flow diagram showing all asset movements, followed by a plain-language
  explanation of what happened. Use this skill whenever the user provides a
  transaction hash and asks to "analyze", "explain", "visualize", "diagram",
  "show me what happened in", or "tell the story of" a transaction. Also trigger
  when the user pastes a tx hash (long hex string starting with 0x) and asks
  anything about it. Always use this skill for transaction hash analysis — do not
  attempt to answer from memory alone.
---

# TRES Transaction Story

Fetch a transaction by hash from TRES Finance, render a flow diagram of all asset
movements, and explain in plain English what happened.

## MCP Server
All calls use the `TRES Finance MCP` server (URL: `https://ai.tres.finance/mcp`).

---

## Step 1 — Authenticate
Call `get_viewer` (no arguments) to verify the session.

---

## Step 2 — Fetch the Transaction

Query the transaction using its hash as the `identifier`:

```graphql
query GetTransactionByHash($hash: String!, $currency: String) {
  transaction(identifier: $hash, currency: $currency, limit: 1) {
    results {
      id
      identifier
      platform
      timestamp
      success
      decodedFunctionName
      methodId
      fromAddress { identifier displayName isInternal customAccountName }
      toAddress   { identifier displayName isInternal customAccountName }
      contract    { identifier contractName protocols applications }
      classification { activity action functionName }
      ledgerSummary
      applications
      protocols
      internalAccounts { id name }
      children {
        id
        amount
        balanceFactor
        platform
        type
        fiatValue
        nonTaxableType
        isInternalTransfer
        financialActionGroup
        belongsTo { id name identifier }
        sender    { identifier displayName isInternal customAccountName }
        recipient { identifier displayName isInternal customAccountName }
        asset {
          identifier
          symbol: key
          assetClass { id symbol verificationStatus }
        }
      }
    }
  }
}
```

Variables: `{ "hash": "<user_provided_hash>", "currency": "usd" }`

> **Fallback**: If the query returns 0 results, retry with `identifier_Contains`
> using the last 20 characters of the hash. Hashes on some chains may be stored
> without the `0x` prefix, so if the result is still empty, strip the prefix and retry.
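
The retry order can be sketched as follows. This is a minimal sketch: `lookup_attempts`, `find_transaction`, and the `run_query` callback are hypothetical names, and it assumes the final retry (without `0x`) goes back to the `identifier` argument.

```python
from typing import Callable, Optional


def lookup_attempts(tx_hash: str) -> list:
    """Hypothetical helper: (filter argument, value) pairs, in the order to try them."""
    attempts = [
        ("identifier", tx_hash),                 # exact match first
        ("identifier_Contains", tx_hash[-20:]),  # then the last 20 characters
    ]
    if tx_hash.lower().startswith("0x"):
        # Assumption: the prefix-stripped retry uses `identifier` again.
        attempts.append(("identifier", tx_hash[2:]))
    return attempts


def find_transaction(tx_hash: str, run_query: Callable[[str, str], list]) -> Optional[dict]:
    """`run_query` is a hypothetical stand-in for the MCP call; it returns `results`."""
    for argument, value in lookup_attempts(tx_hash):
        results = run_query(argument, value)
        if results:
            return results[0]  # stop at the first attempt that finds something
    return None                # caller reports "transaction not found"
```

A substring match is looser than an exact one, so it is worth checking that the returned `identifier` corresponds to the hash the user gave before continuing.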

---

## Step 3 — Parse the Data

From the result, extract:

| Field | Purpose |
|---|---|
| `identifier` | The tx hash |
| `platform` | Blockchain (ETHEREUM, SOLANA, etc.) |
| `timestamp` | Date/time |
| `success` | Did it succeed? |
| `decodedFunctionName` | What smart-contract function was called |
| `fromAddress` / `toAddress` | Top-level sender → receiver |
| `contract.contractName` | Smart contract involved (if any) |
| `classification.activity` + `.action` | TRES classification label |
| `children[]` | Each sub-transaction (individual token movement) |

For each child sub-transaction, extract:
- `asset.assetClass.symbol` — the token symbol (e.g. ETH, USDC)
- `amount` — quantity moved
- `fiatValue` — USD equivalent
- `balanceFactor` — `1` = inflow, `-1` = outflow
- `belongsTo.name` — which internal wallet this belongs to
- `sender.identifier` / `recipient.identifier` — counterparties
- `type` — GAS, TOKEN_TRANSFER, etc.
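
These fields are enough to sort each child into one of the three arrow groups the diagram needs. A minimal sketch, assuming `amount`, `fiatValue`, and `balanceFactor` arrive as numbers or numeric strings and that `fiatValue` and `belongsTo` can be null; `split_movements` and its output keys are hypothetical names.

```python
from decimal import Decimal


def split_movements(children: list) -> dict:
    """Hypothetical helper: group sub-transactions into outflow, inflow, and gas."""
    groups = {"outflow": [], "inflow": [], "gas": []}
    for child in children:
        fiat = child.get("fiatValue")  # assumption: may be null
        movement = {
            "symbol": child["asset"]["assetClass"]["symbol"],
            # Magnitudes only; direction comes from balanceFactor.
            "amount": abs(Decimal(str(child["amount"]))),
            "usd": None if fiat is None else abs(Decimal(str(fiat))),
            "wallet": (child.get("belongsTo") or {}).get("name"),
        }
        # Check GAS first so fees are not also counted as ordinary outflows.
        if child["type"] == "GAS":
            groups["gas"].append(movement)
        elif float(child["balanceFactor"]) > 0:
            groups["inflow"].append(movement)
        else:
            groups["outflow"].append(movement)
    return groups
```

`Decimal` keeps token amounts exact when they are summed later.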

---

## Step 4 — Render the Diagram

Use the `show_widget` tool (Visualizer) to render an HTML widget containing an inline SVG diagram.

---

### PRE-RENDER CHECKLIST — do this before writing a single SVG element

**A. Prepare all label strings first**

For every arrow label (token amount + symbol), apply these formatting rules:
1. Format the amount:
   - amount ≥ 1,000,000 → `"1.2M"` style (1 decimal)
   - amount ≥ 1,000 → `"264K"` or `"12,233"` (comma-separated integer)
   - amount ≥ 1 → round to 2 decimal places max
   - amount < 1 → keep up to 4 significant figures (e.g. `"0.033"`)
2. Truncate the symbol:
   - symbol ≤ 6 chars → use as-is (ETH, USDC, DAI, CRV)
   - symbol 7–10 chars → use as-is only if the full label fits (see items 3–5 of this list)
   - symbol > 10 chars OR contains `+` OR is a compound LP token → replace with `"LP tokens"`
3. Measure the full label: `label = amount + " " + symbol`. Count characters. Multiply by 7. That's the pixel width.
4. The available space for a label = the arrow's x-span minus 20px safety margin.
   - Left gap (wallet→contract): x goes from 136 to 248 → span = 112px → max label = 13 chars
   - Right gap (contract→wallet): x goes from 408 to 504 → span = 96px → max label = 11 chars
5. If `label_px_width > available_space`, shorten further: abbreviate amount to 1 sig fig, or use symbol-only if still too wide.
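
The five rules above can be sketched as one function that tries progressively shorter labels until one fits. The function names and the `is_lp` flag are hypothetical, and trying the `K` form only after the comma form fails is an assumption. Fit is checked in pixels (span minus 20px).

```python
from decimal import Decimal

CHAR_PX = 7                                # estimated width per character
MARGIN_PX = 20                             # safety margin
SPAN_PX = {"outflow": 112, "inflow": 96}   # left gap, right gap


def format_amount(amount: float, compact: bool = False) -> str:
    if amount >= 1_000_000:
        return f"{amount / 1_000_000:.1f}M"
    if amount >= 1_000:
        return f"{amount / 1_000:.0f}K" if compact else f"{amount:,.0f}"
    if amount >= 1:
        return f"{amount:.2f}".rstrip("0").rstrip(".")  # 2 decimals max
    # Up to 4 significant figures; Decimal expands any scientific notation.
    return format(Decimal(f"{amount:.4g}"), "f")


def arrow_label(amount: float, symbol: str, direction: str, is_lp: bool = False) -> str:
    """Hypothetical helper; `is_lp` marks compound LP tokens (detection not shown)."""
    if len(symbol) > 10 or "+" in symbol or is_lp:
        symbol = "LP tokens"
    one_sig_fig = float(f"{amount:.1g}")
    candidates = [
        f"{format_amount(amount)} {symbol}",
        f"{format_amount(amount, compact=True)} {symbol}",  # assumption: K form second
        f"{format_amount(one_sig_fig, compact=True)} {symbol}",
    ]
    available = SPAN_PX[direction] - MARGIN_PX
    for label in candidates:
        if len(label) * CHAR_PX <= available:
            return label
    return symbol  # at most 10 chars (70px), which fits either gap
```

For example, `arrow_label(264123, "CRV", "inflow")` rejects `264,123 CRV` (77px against a 76px budget) and returns `264K CRV`.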

**B. Count the arrows and calculate SVG height**

- Count non-gas arrows (outflows + inflows). Call this `N`.
- Each arrow row occupies 34px of vertical space.
- Base node centre Y = 50 + (N × 34) / 2 (so arrows fan symmetrically around the node centre).
- Gas arrow hangs 60px below the bottom of the left wallet circle.
- SVG height = node_centre_y + node_radius + 80 (gas arrow + label + padding).
- Minimum SVG height = 230px.
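
A minimal sketch of the height arithmetic, assuming `node_radius` is the 46px wallet circle radius; `canvas_metrics` is a hypothetical name.

```python
ROW_PX = 34        # vertical space per arrow row
NODE_RADIUS = 46   # assumption: wallet circle radius
MIN_HEIGHT = 230


def canvas_metrics(n_arrows: int) -> tuple:
    """Hypothetical helper: return (node_centre_y, svg_height) for N non-gas arrows."""
    node_centre_y = 50 + n_arrows * ROW_PX // 2  # 34 is even, so the division is exact
    height = node_centre_y + NODE_RADIUS + 80
    return node_centre_y, max(height, MIN_HEIGHT)
```

The 230px floor applies for up to three arrows; from four arrows on, the formula takes over (`canvas_metrics(4)` gives a centre of 118 and a height of 244).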

**C. Lay out arrow Y positions**

- Space arrows evenly, 34px apart, centred on `node_centre_y`.
- First arrow y = node_centre_y - ((N-1) × 34) / 2
- Each subsequent arrow y += 34
- Outflow arrows (wallet → contract) use left half of diagram.
- Inflow arrows (contract → wallet) use right half.
- If there is exactly 1 inflow and multiple outflows, centre the inflow arrow at `node_centre_y`.
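
The row layout can be sketched as follows. `arrow_rows` is a hypothetical name, and filling rows top to bottom (outflows first, then inflows) is an assumption, since the rules above do not fix an order.

```python
ROW_PX = 34


def arrow_rows(n_out: int, n_in: int) -> tuple:
    """Hypothetical helper: return (outflow y values, inflow y values)."""
    n = n_out + n_in
    centre = 50 + n * ROW_PX // 2
    first = centre - (n - 1) * ROW_PX // 2
    rows = [first + i * ROW_PX for i in range(n)]

    if n_in == 1 and n_out > 1:
        # The single inflow sits on the centre line. Outflows skip that row
        # (it exists only when n is odd) so no two arrows share a y value.
        free = [y for y in rows if y != centre]
        return free[:n_out], [centre]

    # Assumption: outflows take the top rows, inflows the remaining ones.
    return rows[:n_out], rows[n_out:]
```

With two outflows and one inflow, the centre is 101, the outflows land at 67 and 135, and the inflow at 101.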

---

### Fixed node positions (do not change these)

```
ViewBox width: 640
Left wallet circle:    cx=90,  cy=node_centre_y, r=46
Contract rect:         x=248,  y=node_centre_y-55, width=160, height=110, rx=12
Right wallet circle:   cx=550, cy=node_centre_y, r=46

Arrow x coordinates:
  Outflow (left→centre): x1=136, x2=246   midpoint_x=191
  Inflow (centre→right): x1=410, x2=504   midpoint_x=457
  Gas (downward):        x1=x2=90, y1=node_centre_y+46
```

These x values are derived from the node edges and must not be adjusted. They guarantee labels always fall in the clear gap between nodes.
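
Only the vertical values vary between diagrams. A minimal sketch that emits the three nodes at the fixed positions, using the fills and strokes from the color coding table; `svg_frame` is a hypothetical name, and `width="100%"` is an assumption.

```python
def svg_frame(node_centre_y: int, height: int, inner: str = "") -> str:
    """Hypothetical helper: wrap the three fixed nodes plus any extra markup in an SVG."""
    cy = node_centre_y
    nodes = [
        # Left wallet (sender)
        f'<circle cx="90" cy="{cy}" r="46" fill="#EAF3DE" stroke="#639922"/>',
        # Contract, vertically centred on cy (height 110, so the top is cy - 55)
        f'<rect x="248" y="{cy - 55}" width="160" height="110" rx="12" '
        f'fill="#EEEDFE" stroke="#7F77DD"/>',
        # Right wallet (receiver)
        f'<circle cx="550" cy="{cy}" r="46" fill="#dcfce7" stroke="#16a34a"/>',
    ]
    body = "".join(nodes) + inner
    # Assumption: the SVG scales to the widget width.
    return f'<svg viewBox="0 0 640 {height}" width="100%">{body}</svg>'
```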

---

### Arrow label placement rules (no exceptions)

```
Label x = midpoint_x of arrow (191 for outflows, 457 for inflows)
Label y = arrow_y - 12
text-anchor = "middle"
font-size = 10.5px
font-weight = 500
```

**Never** place two labels at the same y coordinate. Arrows 34px apart give labels (at y-12) that are also 34px apart, which is sufficient.

**Never** use `text-anchor="start"` for outflow or inflow labels; always use `"middle"`, anchored at the midpoint x. The gas label follows its own rule (see Gas arrow rules).
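
A minimal sketch that applies these placement rules and rejects a layout with duplicate label heights. `arrows_svg` is a hypothetical name, the 1.5 stroke width is an assumption, and arrowheads and animation are left out.

```python
from html import escape

# direction: (x1, x2, color), from the fixed positions and the color table
ARROWS = {"outflow": (136, 246, "#dc2626"), "inflow": (410, 504, "#16a34a")}


def arrows_svg(arrows: list) -> str:
    """Hypothetical helper: `arrows` holds (direction, y, label) tuples."""
    ys = [y for _, y, _ in arrows]
    if len(set(ys)) != len(ys):
        raise ValueError("two labels would share the same y coordinate")

    parts = []
    for direction, y, label in arrows:
        x1, x2, color = ARROWS[direction]
        mid = (x1 + x2) // 2  # 191 for outflows, 457 for inflows
        parts.append(
            # Assumption: stroke width 1.5
            f'<line x1="{x1}" y1="{y}" x2="{x2}" y2="{y}" stroke="{color}" '
            f'stroke-width="1.5" stroke-dasharray="8 5"/>'
            f'<text x="{mid}" y="{y - 12}" text-anchor="middle" font-size="10.5" '
            f'font-weight="500" fill="{color}">{escape(label)}</text>'
        )
    return "".join(parts)
```

Token symbols come from on-chain data, so the label is escaped before it is placed in markup.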

---

### Node internal text rules

Wallet circle (r=46, so usable text band = ±36px from centre):
```
Line 1 (name):    y = cy - 8,  font-size=11, font-weight=500
Line 2 (address): y = cy + 7,  font-size=9.5, font-family=monospace
Line 3 (role):    y = cy + 21, font-size=9
```
Three lines maximum. Each line must fit within the circle width (chord at that y ≈ 80px = ~11 chars at 9px, ~9 chars at 10px). Truncate wallet names longer than 10 chars.
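
The 80px figure follows from the chord of a circle. A short worked check, where the symbols $c$ (chord) and $d$ (vertical distance from the centre to the text baseline) are introduced here for illustration, and 7px per character is the same rough estimate used for arrow labels:

$$
c(d) = 2\sqrt{r^2 - d^2}, \qquad
c(8) = 2\sqrt{46^2 - 8^2} \approx 90.6, \qquad
c(21) = 2\sqrt{46^2 - 21^2} \approx 81.9
$$

$$
\left\lfloor \frac{81.9}{7} \right\rfloor = 11 \text{ characters on line 3}
$$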

Contract rect (width=160, height=110):
```
Line 1 (name):     y = rect_top + 28, font-size=11, font-weight=500
Line 2 (subname):  y = rect_top + 44, font-size=10
Line 3 (function): y = rect_top + 60, font-size=9.5
Line 4 (address):  y = rect_top + 76, font-size=9, font-family=monospace
Line 5 (type):     y = rect_top + 92, font-size=9
```
Maximum 5 lines. Each line centred at x=328. Lines must fit within 152px (160 - 8px padding each side) → max ~21 chars at 9px. Truncate anything longer.
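
A minimal sketch of the contract text block. `truncate` and `contract_text` are hypothetical names; scaling the 21-character limit down for larger fonts and marking cuts with an ellipsis are assumptions.

```python
from html import escape

# (offset from rect_top, font size, extra attributes) for lines 1 to 5
CONTRACT_LINES = [
    (28, 11, ' font-weight="500"'),
    (44, 10, ""),
    (60, 9.5, ""),
    (76, 9, ' font-family="monospace"'),
    (92, 9, ""),
]


def truncate(text: str, limit: int) -> str:
    """Hypothetical helper: cut to `limit` characters, ellipsis included."""
    return text if len(text) <= limit else text[: limit - 1] + "…"


def contract_text(rect_top: int, lines: list) -> list:
    """Hypothetical helper: one <text> element per line; zip drops anything past line 5."""
    out = []
    for text, (dy, size, extra) in zip(lines, CONTRACT_LINES):
        limit = int(21 * 9 / size)  # assumption: character width scales with font size
        out.append(
            f'<text x="328" y="{rect_top + dy}" text-anchor="middle" '
            f'font-size="{size}"{extra}>{escape(truncate(text, limit))}</text>'
        )
    return out
```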

---

### Gas arrow rules

- Always vertical, pointing down from the bottom of the left wallet circle.
- x1 = x2 = 90 (same as wallet cx)
- y1 = node_centre_y + 46 + 2 (2px gap below circle edge)
- y2 = y1 + 55
- Label: placed to the RIGHT of the line — `x=98, y=(y1+y2)/2, text-anchor="start"`
- Below the arrow tip, add a small pill: rect with label "network fee", centred at x=90.
- Gas label max length: `"0.033 ETH gas"` = 13 chars. Always fits.
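
The gas geometry depends only on `node_centre_y`. A minimal sketch; `gas_geometry` is a hypothetical name, and the pill size (80×16px, 4px below the tip) is an assumption chosen to stay inside the computed SVG height.

```python
def gas_geometry(node_centre_y: int) -> dict:
    """Hypothetical helper: coordinates for the gas line, its label, and the pill."""
    x = 90                       # same as the left wallet cx
    y1 = node_centre_y + 46 + 2  # 2px below the circle edge
    y2 = y1 + 55
    pill_w, pill_h, pill_gap = 80, 16, 4  # assumption: pill dimensions
    return {
        "line": (x, y1, x, y2),
        "label": (98, (y1 + y2) / 2),  # drawn with text-anchor="start"
        # (x, y, width, height), horizontally centred on the line
        "pill": (x - pill_w // 2, y2 + pill_gap, pill_w, pill_h),
    }
```

With these values the pill's bottom edge is at `node_centre_y + 123`, inside the `node_centre_y + 126` that the height formula reserves.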

---

### Color coding

| Element | Fill | Stroke/Color |
|---|---|---|
| Internal wallet (sender) | `#EAF3DE` | `#639922` |
| Internal wallet (receiver) | `#dcfce7` | `#16a34a` |
| Smart contract | `#EEEDFE` | `#7F77DD` |
| Outflow arrow | — | `#dc2626` |
| Inflow arrow | — | `#16a34a` |
| Gas arrow | — | `#ea580c` |
| Outflow label text | — | `#dc2626` |
| Inflow label text | — | `#16a34a` |
| Gas label text | — | `#ea580c` |

---

### Animation

```css
@keyframes flowDash { to { stroke-dashoffset: -40; } }
@keyframes fadeUp   { from { opacity:0; transform:translateY(14px); } to { opacity:1; transform:translateY(0); } }

Outflow arrows: stroke-dasharray:8 5; animation: flowDash 1.1s linear infinite;
Inflow arrows:  stroke-dasharray:8 5; animation: flowDash 1.1s linear infinite;
Gas arrow:      stroke-dasharray:4 4; animation: flowDash 1.7s linear infinite;
Cards/sections: opacity:0; animation: fadeUp .5s ease forwards; (staggered delays)
```

---

### Header

Single line of plain text, no pill badges:
```
[hash-pill: 0xABCD...1234]   Chain · Date · function() · ✓ success
```
Hash pill style: monospace, 11px, bg-secondary, border, border-radius 6px, padding 4px 10px.
Everything else: 12px, color-text-secondary. Success mark: color-text-success, font-weight 500.
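
A minimal sketch of the header strings. `short_hash` and `header_text` are hypothetical names; an ISO 8601 `timestamp`, the `✗ failed` wording, and dropping the function segment when `decodedFunctionName` is null are assumptions.

```python
def short_hash(tx_hash: str) -> str:
    """Hypothetical helper: first 6 and last 4 characters, for the hash pill."""
    return f"{tx_hash[:6]}...{tx_hash[-4:]}"


def header_text(tx: dict) -> str:
    """Hypothetical helper: the plain-text part that follows the pill."""
    parts = [tx["platform"].title(), tx["timestamp"][:10]]  # assumption: ISO 8601
    if tx.get("decodedFunctionName"):                       # assumption: may be null
        parts.append(f'{tx["decodedFunctionName"]}()')
    parts.append("✓ success" if tx["success"] else "✗ failed")  # assumption: failure wording
    return " · ".join(parts)
```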

---

### Stat cards (below diagram)

3-column grid with one card each for total sent (red), total received (green), and gas paid (orange).
Format values as: `−$272,910` / `264K LP` / `0.127 ETH`. Keep under 12 chars.
Sublabel: 11px, muted, shows token breakdown if multiple assets.
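
A minimal sketch of the USD card value under the 12-character limit. `usd_card_value` is a hypothetical name; switching to the `M` form for long totals and returning `None` when any fiat value is missing are assumptions.

```python
from typing import Optional


def usd_card_value(fiat_values: list, sign: str = "") -> Optional[str]:
    """Hypothetical helper: total USD string, or None if any value is missing."""
    if any(value is None for value in fiat_values):
        return None  # assumption: a partial total would mislead, so show token amounts instead
    total = float(sum(fiat_values))
    text = f"{sign}${total:,.0f}"
    if len(text) >= 12:  # must stay under 12 characters
        text = f"{sign}${total / 1_000_000:,.1f}M"
    return text
```

When it returns `None`, the card can fall back to a token amount such as `264K LP`.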

---

### Footer route card

`[function() badge]  via ContractName  · [protocol tag] [protocol tag]  [Explain X ↗ button]`

- Function badge: yellow bg `#FEF9C3`, text `#854d0e`, border-radius 6px.
- Protocol tags: bg-secondary, border, border-radius 4px, 11px.
- Button: calls `sendPrompt('How does [ContractName/protocol] work?')`
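
A contract name containing a quote would break a hand-built `onclick` string. A minimal sketch that escapes the name for both JavaScript and HTML; `explain_button` is a hypothetical name, and it assumes `sendPrompt` is available as a global function inside the widget.

```python
import html
import json


def explain_button(name: str) -> str:
    """Hypothetical helper. Assumption: sendPrompt is a global in the widget."""
    js_string = json.dumps(f"How does {name} work?")  # valid JavaScript string literal
    onclick = html.escape(f"sendPrompt({js_string})")  # safe inside an HTML attribute
    return f'<button onclick="{onclick}">Explain {html.escape(name)} ↗</button>'
```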

---

## Step 5 — Plain-Language Explanation

After the diagram, write a short explanation (3–6 sentences) in simple, non-technical
language. Cover:

1. **What happened**: The core action (swap, transfer, deposit, stake, etc.)
2. **Who was involved**: Wallets and contracts in plain terms
3. **What moved**: Which assets changed hands and in what direction
4. **Net result**: What the org's wallets ended up with / paid out

**Tone**: Imagine explaining to someone who understands crypto but not accounting.
Avoid jargon like "balanceFactor", "sub-transaction", "FIFO". Say "sent", "received",
"paid as gas", "swapped X for Y", etc.

**Example**:
> This was a token swap on Uniswap. Your wallet (Main Treasury) sent 1,000 USDC to
> the Uniswap V3 router contract, which in turn sent back 0.412 ETH (worth ~$1,020).
> You also paid 0.003 ETH (~$7.40) in gas fees to the Ethereum network.
> Net result: you traded stablecoins for ETH at roughly $2,476 per ETH.
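
When quoting a per-unit price, keep the rate the wallet actually got separate from the rate implied by the USD valuation. A short worked check on the example's figures, assuming 1 USDC is worth about one US dollar:

$$
\text{execution price} = \frac{\text{sent}}{\text{received}} = \frac{1000}{0.412} \approx 2427 \ \text{USD/ETH}
$$

$$
\text{valuation price} = \frac{\text{USD value received}}{\text{received}} = \frac{1020}{0.412} \approx 2476 \ \text{USD/ETH}
$$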

---

## Error Handling

| Situation | Action |
|---|---|
| Transaction not found | Tell user the hash wasn't found in TRES. Ask if they want to check the hash or try a different one. |
| No children (empty sub-txs) | Show header only; note "No asset movements recorded — the tx may be a failed or contract-only interaction." |
| Missing fiat values | Show amounts without USD; note "USD value unavailable for some assets." |
| Auth failure | Tell user to check TRES connection and re-authenticate. |
