---
name: tres-upload-tx-header-validation
description: "The exact column header names required by the TRES Finance bulk transaction CSV upload. Use whenever building, fixing, or validating the header row of a TRES manual transaction or sub-transaction upload CSV — especially after an upload fails with \"Missing required column(s): ...\". Trigger phrases include: 'fix my CSV headers', 'bulk transaction upload failed', 'missing required columns', 'validate TRES upload CSV', 'transaction CSV template headers'. This skill is ONLY about the header naming convention; it does not cover row values or upload workflow. Do NOT trigger for contacts import CSV (use tres-import-contacts), wallet upload CSV (use tres-wallets-upload), or general CSV parsing unrelated to bulk TX upload headers."
---

# TRES CSV header naming convention

TRES validates the CSV **header row against human-readable display names** (with spaces and title case), NOT snake_case keys. If the names are wrong, the upload fails with an error that lists the required columns it could not find:

```
Missing required column(s): Year, Month, Day, Time, Organizational Wallet, Participating Wallet, Network, Direction, Financial Action, Asset Identifier, Amount, Fiat Currency, Transaction Hash, Transfer ID, Function Name, Method ID
```

## The required header row (exact, in order)

```
Year,Month,Day,Time,Organizational Wallet,Participating Wallet,Network,Direction,Financial Action,Asset Identifier,Amount,Fiat Value,Fiat Currency,Transaction Hash,Transfer ID,Function Name,Method ID
```
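
A minimal sketch for generating this row from a single list instead of retyping it. The column names come from the row above; the helper name `build_template` is hypothetical.

```python
import csv
import io

# Display names from the required header row, columns A through Q.
HEADER = [
    "Year", "Month", "Day", "Time",
    "Organizational Wallet", "Participating Wallet",
    "Network", "Direction", "Financial Action",
    "Asset Identifier", "Amount", "Fiat Value", "Fiat Currency",
    "Transaction Hash", "Transfer ID", "Function Name", "Method ID",
]


def build_template() -> str:
    """Hypothetical helper: return CSV text containing only the header row."""
    buffer = io.StringIO()
    csv.writer(buffer).writerow(HEADER)
    return buffer.getvalue()


print(build_template(), end="")
```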

## Rules

- Use these names **verbatim**, with exact spelling, spacing, and title case. They are display names, not field keys.
- Keep the **order** above (columns A→Q).
- `Fiat Value` (column L) is the only optional column: it does not appear in the "Missing required column(s)" error. Include it in the header anyway so the template stays aligned; its cells may be left blank.
- The other 16 columns must appear in the header row even if a given cell is empty.
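
The rules above can be sketched as a local pre-upload check. This is an approximation, not the TRES validator: `check_header` is a hypothetical helper, exact case-sensitive matching is assumed from the verbatim rule, and only the first message mirrors the TRES error wording (the others are illustrative).

```python
import csv
import io

# Display names in the required order, columns A through Q.
HEADER = [
    "Year", "Month", "Day", "Time",
    "Organizational Wallet", "Participating Wallet",
    "Network", "Direction", "Financial Action",
    "Asset Identifier", "Amount", "Fiat Value", "Fiat Currency",
    "Transaction Hash", "Transfer ID", "Function Name", "Method ID",
]
OPTIONAL = "Fiat Value"


def check_header(csv_text: str) -> list[str]:
    """Hypothetical helper: list the header problems found in csv_text."""
    row = next(csv.reader(io.StringIO(csv_text)), [])
    problems = []

    # Assumption: names are compared exactly, including case and spacing.
    missing = [name for name in HEADER if name != OPTIONAL and name not in row]
    if missing:
        problems.append("Missing required column(s): " + ", ".join(missing))

    # Optional for TRES, but recommended so the template stays aligned.
    if OPTIONAL not in row:
        problems.append("Add Fiat Value as column L")

    # The recognized names must appear once each, in template order.
    present = [name for name in row if name in HEADER]
    if present != [name for name in HEADER if name in row]:
        problems.append("Columns are out of order or duplicated")

    unknown = [name for name in row if name not in HEADER]
    if unknown:
        problems.append("Unrecognized column(s): " + ", ".join(unknown))

    return problems


valid = ",".join(HEADER)
print(check_header(valid))  # []
print(check_header(valid.replace("Year,Month", "Month,Year")))
# ['Columns are out of order or duplicated']
```

An empty list means only that the header follows these rules; row values are not checked.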

## Common mistake this prevents

The common mistake is writing programmatic snake_case headers such as `year,month,day,time,wallet_address,third_party,network,direction,type,asset_identifier,amount,fiat_value,fiat_currency,hash,transfer_id,function_name,method_id`. TRES rejects these and expects the display names above instead (e.g. `Organizational Wallet`, not `wallet_address`; `Participating Wallet`, not `third_party`; `Financial Action`, not `type`; `Transaction Hash`, not `hash`).
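
One possible repair is to rename the header cells by lookup and leave the data values alone. In this sketch, `fix_header` is a hypothetical helper; the four pairs named above are stated explicitly, while the remaining pairs are assumed from matching column positions in the two header rows.

```python
import csv
import io

DISPLAY_NAMES = {
    # Pairs stated explicitly in this skill.
    "wallet_address": "Organizational Wallet",
    "third_party": "Participating Wallet",
    "type": "Financial Action",
    "hash": "Transaction Hash",
    # Assumption: pairs inferred from matching column positions.
    "year": "Year",
    "month": "Month",
    "day": "Day",
    "time": "Time",
    "network": "Network",
    "direction": "Direction",
    "asset_identifier": "Asset Identifier",
    "amount": "Amount",
    "fiat_value": "Fiat Value",
    "fiat_currency": "Fiat Currency",
    "transfer_id": "Transfer ID",
    "function_name": "Function Name",
    "method_id": "Method ID",
}


def fix_header(csv_text: str) -> str:
    """Hypothetical helper: rename snake_case header cells to display names."""
    rows = list(csv.reader(io.StringIO(csv_text)))
    if not rows:
        return csv_text
    # Names without a mapping are kept unchanged for manual review.
    rows[0] = [DISPLAY_NAMES.get(name, name) for name in rows[0]]
    output = io.StringIO()
    csv.writer(output, lineterminator="\n").writerows(rows)
    return output.getvalue()


print(fix_header("wallet_address,third_party,type,hash\n"), end="")
# Organizational Wallet,Participating Wallet,Financial Action,Transaction Hash
```

The sketch only renames columns. It does not reorder them or add missing ones, so compare the result against the required header row before uploading.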
