---
name: tres-wallets-upload
description: >
  Upload and onboard multiple on-chain wallets or exchange accounts into Tres Finance.
  Use this skill whenever the user wants to add wallets, onboard wallets, import wallets,
  upload wallet addresses, ingest wallets, or connect exchanges into Tres — whether from
  a file (CSV/Excel) or by typing them manually. This skill guides Claude through the full
  flow: wallet type selection → input collection → validation → preview with editable
  HTML table → exchange credential collection (if exchange) → user confirmation → batch
  creation via the TRES MCP API. Always trigger this skill for wallet onboarding, wallet
  data ingestion, or any request to "add wallets to Tres".
compatibility: "Requires TRES Finance MCP connected (https://ai.tres.finance/mcp)"
---

# TRES Wallet Upload Skill

Onboard on-chain wallets and exchange accounts into Tres Finance with validation, preview, and confirmation.

---

> ⚠️ **EXECUTION RULE (READ BEFORE STARTING):**
> This skill is a strict sequential checklist. You MUST follow every step in the exact order written; do not skip, merge, or reorder steps. Verify that the current step is fully complete before moving to the next one. Steps that involve API calls (schema fetch, existing-wallet check, batch mutation) are mandatory: never skip them to save time or because the results seem obvious. The only exception is the existing-wallet check for batches over 200 wallets (Step OC-4). If you catch yourself about to skip a step, stop and execute it first.

---

## Step 0 — Ask Wallet Type

Before doing anything else, ask the user what kind of wallet they want to add using `ask_user_input_v0`:

```
question: "What would you like to add to Tres?"
options:
  - "On-Chain Wallets (Ethereum, Solana, Bitcoin, etc.)"
  - "Exchange Accounts (Binance, Coinbase, Kraken, etc.)"
type: single_select
```

- If the user selects **On-Chain Wallets** → proceed to **[ON-CHAIN FLOW]** (Step OC-1)
- If the user selects **Exchange Accounts** → proceed to **[EXCHANGE FLOW]** (Step EX-1)

---

# ON-CHAIN FLOW

---

## Step OC-1 — Ask for Input Method

Ask the user how they want to provide their on-chain wallets using `ask_user_input_v0`:

```
question: "How would you like to add your wallets?"
options:
  - "Upload a file (CSV or Excel)"
  - "Enter manually in a table"
type: single_select
```

Wait for the user's response, then proceed to the matching option in Step OC-2.

---

## Step OC-2 — Collect Wallet Data

### Option A: File Upload
If the user selects "Upload a file" (or uploads a CSV or Excel file directly):
- Read the file with pandas / openpyxl from `/mnt/user-data/uploads/`
- Expected columns (flexible): `name`, `address` (or `identifier`), `network` (or `platform`), `tags` (optional), `description` (optional)
- Normalise header names (case-insensitive, strip spaces, accept aliases)
- Parse into a list of wallet dicts, then proceed to Step OC-3
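
A minimal sketch of the header normalisation for CSV input. It uses the standard `csv` module so it runs without pandas. The helper name `parse_wallet_csv` is hypothetical, and comma-separated tags inside the `tags` column are an assumption borrowed from the manual format.

```python
import csv
import io

# Lowercased header aliases mapped to the field names validated in Step OC-4.
HEADER_ALIASES = {
    "name": "name",
    "address": "identifier",
    "identifier": "identifier",
    "network": "parentPlatform",
    "platform": "parentPlatform",
    "tags": "tags",
    "description": "description",
}


def parse_wallet_csv(text):
    """Hypothetical helper: turn CSV text into a list of wallet dicts."""
    wallets = []
    for row in csv.DictReader(io.StringIO(text)):
        wallet = {}
        for header, value in row.items():
            key = HEADER_ALIASES.get((header or "").strip().lower())
            if key:  # unknown columns are ignored
                wallet[key] = (value or "").strip()
        # Assumption: tags are comma-separated within a single cell.
        raw_tags = wallet.get("tags", "")
        wallet["tags"] = [t.strip() for t in raw_tags.split(",") if t.strip()]
        wallets.append(wallet)
    return wallets
```

The same alias map can be applied to the column names of a DataFrame loaded from an Excel file.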

### Option B: Simple Manual Entry (conversational)
If the user selects "Enter manually in a table":
- **Do NOT render an HTML widget.** Instead, ask the user to provide their wallets in plain text, one per line, in this format:
  ```
  Name | Address | Network | Tags (optional)
  ```
  Example:
  ```
  Treasury Hot | 0xABCD...1234 | ETHEREUM | defi,treasury
  Cold Storage | bc1q...xyz | BITCOIN |
  ```
- Once the user pastes their wallets, parse the lines into a list of wallet dicts, then proceed to Step OC-4.
- If the user is unsure of the network name, tell them to type it as best they can and you will fuzzy-match it to the correct `ParentPlatform` value.
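
One way to parse the pasted lines, as a sketch. The helper name `parse_manual_lines` is hypothetical; padding short lines with empty strings is a design assumption so that missing fields surface as validation errors instead of parser crashes.

```python
def parse_manual_lines(text):
    """Hypothetical helper: parse 'Name | Address | Network | Tags' lines."""
    wallets = []
    for line in text.splitlines():
        if not line.strip():
            continue  # skip blank lines
        parts = [part.strip() for part in line.split("|")]
        # Assumption: pad to four fields so missing values are caught by validation.
        parts += [""] * (4 - len(parts))
        name, address, network, tags = parts[:4]
        wallets.append({
            "name": name,
            "identifier": address,
            "parentPlatform": network,
            "tags": [t.strip() for t in tags.split(",") if t.strip()],
        })
    return wallets
```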

---

## Step OC-3 — Fetch Live Platform List from Schema

**Always** fetch the `ParentPlatform` enum values live from the TRES MCP schema; never hardcode them. Use:

```
# Via the TRES MCP introspect tool (a tool call, not a GraphQL query):
introspect("ParentPlatform")
```

This returns the full list of valid enum values to use in the network dropdown and for validation.

### Identifying exchanges vs on-chain wallets

To filter the ParentPlatform list to on-chain platforms only, exclude any value that matches a known exchange/custodian. The authoritative live list of supported exchanges is fetched in the Exchange Flow (Step EX-1). As a local heuristic for the on-chain filter, exclude these:

```
ANCHORAGE, AQUANOW, ASCENDEX, B2C2, BACKPACK, BINANCE_EXCHANGE, BINANCE_EXCHANGE_TR,
BITCOIN_SUISSE, BITFINEX, BITGET, BITGO, BITMEX, BITSO, BITSTAMP, BITVAVO, BREX,
BTC_MARKETS, BTCTURK, BULLISH, BYBIT, CEFFU, CIRCLE, COBO, COINBASE, COINBASE_COMMERCE,
COINBASE_EXCHANGE, COINBASE_INTERNATIONAL, COINBASE_PRIME, COINEX, COPPER, CRYPTOCOM,
CRYPTOCOM_EXCHANGE, CUSTOMERS_BANK, DERIBIT, EQUALSMONEY, FALCONX, FIDELITY,
FIFTH_THIRD_BANK, FIREBLOCKS, FORDEFI_UTXO, FTX, FTXUS, GATEIO, GEMINI, HITBTC, HTX,
KRAKEN, KRAKEN_CUSTODY, KRAKEN_FUTURES, KUCOIN, LAYERONE, LEDGER_ENTERPRISE, LMAX,
LUKKA, M2, MERCADO, MERCURY, MERCURY_TREASURY, MEOW, MEOW_TREASURY, MESH_PAYMENTS,
MORGAN_STANLEY, NONCO, OKX, PAXFUL, PARADEX, QONTO, QREDO, REVOLUT_FR, REVOLUT_UK,
SVB_GO, SVB_ONLINE, SYGNUM, TALOS, VERTEX, WHITEBIT, WINTERMUTE, WISE_US,
BANK_HAPOALIM_BIZ, BANK_HAPOALIM_INTERNATIONAL, BANK_OF_AMERICA,
BANQUE_POPULAIRE_RIVES_DE_PARIS, CHASE, CHECKOUT
```

Any platform NOT in this list is treated as an on-chain wallet requiring a standard blockchain address.
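
The filter amounts to a set difference. A minimal sketch, assuming the enum values have already been extracted into a list of strings; both helper names are hypothetical.

```python
def parse_exclusions(raw):
    """Hypothetical helper: parse the comma-separated exclusion list (may span lines)."""
    return {item.strip() for item in raw.split(",") if item.strip()}


def on_chain_platforms(all_platforms, exclusions):
    """Hypothetical helper: keep every platform that is not a known exchange/custodian."""
    return sorted(p for p in all_platforms if p not in exclusions)
```

Because the list is a local heuristic, a newly added exchange passes through as on-chain until the list is updated.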

---

## Step OC-4 — Validate Wallets

Run ALL checks below. Collect errors per-row; do NOT abort early.

### Required field checks
| Field | Rule |
|-------|------|
| `name` | Non-empty string |
| `identifier` | Non-empty string |
| `parentPlatform` | Must be a valid `ParentPlatform` enum value (from live schema) |
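
A sketch of these checks that collects every error for a row instead of stopping at the first. The helper name and the error wording are hypothetical.

```python
def required_field_errors(wallet, valid_platforms):
    """Hypothetical helper: return all required-field errors for one row."""
    errors = []
    for key in ("name", "identifier"):
        value = wallet.get(key)
        if not isinstance(value, str) or not value.strip():
            errors.append(f"Missing {key}")
    # valid_platforms is the live ParentPlatform list from Step OC-3.
    if wallet.get("parentPlatform") not in valid_platforms:
        errors.append("Unknown parentPlatform")
    return errors
```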

### Network name normalisation
If a network name from a file or manual entry is lowercase or mixed-case (e.g. `tezos`, `Ethereum`), uppercase it and fuzzy-match it to the nearest valid `ParentPlatform` enum value. Add a warning to the preview that notes the normalisation and asks the user to confirm it.
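
A minimal sketch using `difflib` from the standard library as the fuzzy matcher. The choice of matcher, the `0.6` cutoff, the space-to-underscore rule, and the helper name are assumptions.

```python
import difflib


def normalise_network(raw, valid_platforms):
    """Hypothetical helper: return (platform or None, needs_confirmation)."""
    # Assumption: enum values use underscores where users might type spaces.
    candidate = raw.strip().upper().replace(" ", "_")
    if candidate in valid_platforms:
        return candidate, candidate != raw
    # Assumption: a similarity ratio of 0.6 is close enough to suggest a match.
    matches = difflib.get_close_matches(candidate, list(valid_platforms), n=1, cutoff=0.6)
    return (matches[0] if matches else None), True
```

A `None` result means no plausible match was found, so the user has to pick the network.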

### Address format validation per network (on-chain only)
Apply these regex rules for on-chain wallets. Skip for exchanges.

| Network(s) | Rule |
|---|---|
| ETHEREUM, BNB, POLYGON, AVALANCHE_*, ARBITRUM, OPTIMISM, BASE, FANTOM, MOONBEAM, and other EVM chains | `^0x[0-9a-fA-F]{40}$` |
| BITCOIN | P2PKH `1...`, P2SH `3...`, or Bech32 `bc1...` — 25–62 chars |
| SOLANA | Base58, 32–44 chars: `^[1-9A-HJ-NP-Za-km-z]{32,44}$` |
| TRON | `^T[1-9A-HJ-NP-Za-km-z]{33}$` |
| TEZOS | `^tz[123][1-9A-HJ-NP-Za-km-z]{33}$` |
| SUI, APTOS | `^0x[0-9a-fA-F]{62,64}$` |
| STELLAR | Starts with `G`, 56 chars |
| RIPPLE | Starts with `r`, 25–34 chars |
| CARDANO | Starts with `addr1`, length > 50 |
| NEAR | Ends in `.near` OR 64-char hex |
| TON | Starts with `EQ` or `UQ`, 48 chars |
| ALGORAND | 58-char Base32 uppercase |
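
The table can be encoded roughly as follows. This sketch checks format only (no checksums). Where the table gives just a prefix and a length, the allowed character set is an assumption; the helper name is hypothetical, and the EVM set covers only the chains named in the table.

```python
import re

BASE58 = "[1-9A-HJ-NP-Za-km-z]"
EVM_PATTERN = r"0x[0-9a-fA-F]{40}"
EVM_NETWORKS = {"ETHEREUM", "BNB", "POLYGON", "ARBITRUM", "OPTIMISM",
                "BASE", "FANTOM", "MOONBEAM"}

# Assumption: prefix/length-only rules accept any non-whitespace characters
# (alphanumerics only for BITCOIN).
PATTERNS = {
    "BITCOIN": r"(?=.{25,62}$)(?:1|3|bc1)[0-9A-Za-z]+",
    "SOLANA": BASE58 + "{32,44}",
    "TRON": "T" + BASE58 + "{33}",
    "TEZOS": "tz[123]" + BASE58 + "{33}",
    "SUI": r"0x[0-9a-fA-F]{62,64}",
    "APTOS": r"0x[0-9a-fA-F]{62,64}",
    "STELLAR": r"G\S{55}",
    "RIPPLE": r"r\S{24,33}",
    "CARDANO": r"addr1\S{46,}",
    "NEAR": r"\S+\.near|[0-9a-fA-F]{64}",
    "TON": r"(?:EQ|UQ)\S{46}",
    "ALGORAND": r"[A-Z2-7]{58}",
}


def is_valid_address(address, network):
    """Hypothetical helper: True/False, or None when no rule covers the network."""
    if network in EVM_NETWORKS or network.startswith("AVALANCHE_"):
        pattern = EVM_PATTERN
    else:
        pattern = PATTERNS.get(network)
    if pattern is None:
        return None
    return re.fullmatch(pattern, address) is not None
```

Returning `None` keeps "no rule available" distinct from "invalid", so networks missing from the table are not rejected by accident.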

### Network–address mismatch detection
Flag obvious mismatches (e.g. `0x...` address on SOLANA network, or Bitcoin address on ETHEREUM).
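
A sketch covering the two example cases. The network groupings are derived from the format table, and the helper name and messages are hypothetical.

```python
import re

EVM_NETWORKS = {"ETHEREUM", "BNB", "POLYGON", "ARBITRUM", "OPTIMISM",
                "BASE", "FANTOM", "MOONBEAM"}
# Networks whose format rules never allow a 0x prefix.
NON_HEX_NETWORKS = {"BITCOIN", "SOLANA", "TRON", "TEZOS", "STELLAR",
                    "RIPPLE", "CARDANO", "TON", "ALGORAND"}
BITCOIN_LIKE = re.compile(r"(?=.{25,62}$)(?:1|3|bc1)[0-9A-Za-z]+")


def detect_mismatch(address, network):
    """Hypothetical helper: describe an obvious mismatch, or return None."""
    if address.startswith("0x") and network in NON_HEX_NETWORKS:
        return f"0x-prefixed address on {network}"
    if network in EVM_NETWORKS and BITCOIN_LIKE.fullmatch(address):
        return f"Bitcoin-style address on {network}"
    return None
```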

### Duplicate detection

**Within-batch duplicates:**
Flag rows sharing the same `(identifier, parentPlatform)` pair. Mark every row in such a group as an error.
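
A minimal sketch that groups rows by the pair and reports 1-based row numbers. The helper name is hypothetical, and lowercasing only `0x` addresses is an assumption: hex addresses that differ in case refer to the same account, while Base58 is case-sensitive.

```python
from collections import defaultdict


def duplicate_rows(wallets):
    """Hypothetical helper: 1-based row numbers that share an (address, network) pair."""
    groups = defaultdict(list)
    for row, wallet in enumerate(wallets, start=1):
        address = wallet["identifier"]
        # Assumption: only hex addresses are compared case-insensitively.
        if address.startswith("0x"):
            address = address.lower()
        groups[(address, wallet["parentPlatform"])].append(row)
    return sorted(r for rows in groups.values() if len(rows) > 1 for r in rows)
```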

**Existing-wallet check against Tres (batches ≤ 200 wallets):**
```graphql
{
  internalAccount(identifier_In: ["addr1", "addr2", ...]) {
    results { id name identifier parentPlatform }
  }
}
```
Build a lookup: `key = identifier.toLowerCase() + "|" + parentPlatform.toUpperCase()`
- Match → mark as **⚠️ warning**: `"Exists (ID: XXXXX)"` (the API updates the existing wallet instead of creating a duplicate)
- The preview summary line must show: `X new | Y already exist | Z errors`

For batches > 200: skip the API check, show a note in the preview.
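
A sketch of the lookup, assuming `results` is the `internalAccount.results` list returned by the query. The helper names are hypothetical.

```python
EXISTING_CHECK_LIMIT = 200


def lookup_key(identifier, platform):
    """Hypothetical helper: the case-normalised key described above."""
    return identifier.lower() + "|" + platform.upper()


def should_check_existing(wallets):
    """Hypothetical helper: the API check runs only for batches of 200 or fewer."""
    return len(wallets) <= EXISTING_CHECK_LIMIT


def existing_ids(wallets, results):
    """Hypothetical helper: the Tres id for each wallet, or None if it is new."""
    index = {lookup_key(r["identifier"], r["parentPlatform"]): r["id"] for r in results}
    return [index.get(lookup_key(w["identifier"], w["parentPlatform"])) for w in wallets]
```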

---

## Step OC-5 — Show Text Preview

> 🚫 **HARD GATE:** Do NOT render this preview until Step OC-4 (validation) AND the existing-wallet Tres API check are both fully complete. Showing the preview without the API check is a violation of this skill, except for batches over 200 wallets, where Step OC-4 skips the check and the preview must say so.

**Do NOT render an HTML widget.** Instead, present the wallet data as a clean markdown table in plain text so the user can review it:

```
| # | Name | Address | Network | Tags | Status |
|---|------|---------|---------|------|--------|
| 1 | Treasury Hot | 0xABCD...1234 | ETHEREUM | defi | ✅ New |
| 2 | Cold Wallet | bc1q...xyz | BITCOIN | | ⚠️ Exists (ID: 12345) |
| 3 | Bad Wallet | invalid-addr | SOLANA | | ❌ Invalid address |
```

- Show a summary line: `X new | Y already exist | Z errors`
- List all errors below the table with row number and description:
  ```
  Errors:
  - Row 3 (Bad Wallet): Invalid SOLANA address format
  ```
- If there are errors, ask the user to correct or remove the affected rows and re-submit the data (re-upload the file or re-paste the lines) before proceeding
- If there are only warnings (existing wallets), ask: "Ready to upload? Existing wallets will be updated. Type **yes** to confirm."
- If all rows are valid, ask: "Ready to upload N wallets to Tres Finance. Type **yes** to confirm."

When the user confirms → proceed to Step OC-6.
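
The preview layout can be sketched as follows. The per-row keys `errors` and `existing_id` and the helper name are hypothetical stand-ins for whatever Step OC-4 records.

```python
def render_preview(rows):
    """Hypothetical helper: markdown table, summary line, and error list."""
    lines = ["| # | Name | Address | Network | Tags | Status |",
             "|---|------|---------|---------|------|--------|"]
    new = existing = failed = 0
    errors = []
    for i, row in enumerate(rows, start=1):
        # Assumption: errors take precedence over the "exists" warning.
        if row.get("errors"):
            status = "❌ " + row["errors"][0]
            failed += 1
            errors += [f"- Row {i} ({row['name']}): {e}" for e in row["errors"]]
        elif row.get("existing_id") is not None:
            status = f"⚠️ Exists (ID: {row['existing_id']})"
            existing += 1
        else:
            status = "✅ New"
            new += 1
        tags = ",".join(row.get("tags", []))
        lines.append(f"| {i} | {row['name']} | {row['identifier']} | "
                     f"{row['parentPlatform']} | {tags} | {status} |")
    lines += ["", f"{new} new | {existing} already exist | {failed} errors"]
    if errors:
        lines += ["", "Errors:"] + errors
    return "\n".join(lines)
```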

---

## Step OC-6 — Final Confirmation

When Claude receives `TRES_WALLET_UPLOAD_CONFIRMED:`:
1. Parse the JSON payload
2. Present a plain-text summary:
   ```
   About to upload N wallets to Tres Finance:
   - 3 ETHEREUM wallets
   - 2 SOLANA wallets
   - 1 TEZOS wallet (will update existing)

   Shall I proceed?
   ```
3. Wait for explicit user confirmation ("yes", "confirm", "go ahead"), then proceed to Step OC-7
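
A small sketch of how the summary could be built. The helper name and the `existing_id` key (set when a wallet already exists in Tres) are hypothetical.

```python
from collections import Counter


def confirmation_summary(wallets):
    """Hypothetical helper: counts per network, with updates listed separately."""
    counts = Counter(
        (w["parentPlatform"], w.get("existing_id") is not None) for w in wallets
    )
    lines = [f"About to upload {len(wallets)} wallets to Tres Finance:"]
    for (network, is_update), count in counts.items():
        noun = "wallet" if count == 1 else "wallets"
        suffix = " (will update existing)" if is_update else ""
        lines.append(f"- {count} {network} {noun}{suffix}")
    lines += ["", "Shall I proceed?"]
    return "\n".join(lines)
```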

---

## Step OC-7 — Execute Batch Upload

Call `updateBatchInternalAccounts` via TRES MCP:

```graphql
mutation UpdateBatchInternalAccounts($internalAccounts: [InternalAccountInput]) {
  updateBatchInternalAccounts(internalAccounts: $internalAccounts) {
    internalAccounts {
      id
      name
      identifier
      parentPlatform
      status
    }
    validationResults {
      iaIdentifier
      validationResult {
        issueType
        errorMessage
      }
    }
  }
}
```

Each entry in the `internalAccounts` variable has this shape:
```json
{
  "name": "Treasury Hot",
  "identifier": "0xABCD...",
  "parentPlatform": "ETHEREUM",
  "tags": ["defi", "treasury"],
  "enforceCollectTransactions": true
}
```

Note: `platformKeys` is not included for on-chain wallets.
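
A sketch of assembling the mutation variables. The helper name is hypothetical, and it sends only the fields shown in the example; whether `InternalAccountInput` also accepts `description` is not stated here, so it is left out.

```python
def build_wallet_variables(wallets):
    """Hypothetical helper: wrap wallets in the $internalAccounts variable."""
    return {
        "internalAccounts": [
            {
                "name": w["name"],
                "identifier": w["identifier"],
                "parentPlatform": w["parentPlatform"],
                "tags": w.get("tags", []),
                "enforceCollectTransactions": True,
                # platformKeys is intentionally absent for on-chain wallets.
            }
            for w in wallets
        ]
    }
```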

### Chunking
If the batch has more than 100 wallets, split it into chunks of 50 and call the mutation once per chunk, sequentially.
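
A minimal sketch of the rule, with a hypothetical helper name:

```python
def chunk_batch(wallets, threshold=100, size=50):
    """Hypothetical helper: one chunk up to the threshold, fixed-size chunks above it."""
    if len(wallets) <= threshold:
        return [wallets]
    return [wallets[i:i + size] for i in range(0, len(wallets), size)]
```

For example, 100 wallets go out in a single call, while 120 wallets become three calls of 50, 50, and 20.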

### Result handling
- Parse `validationResults` and surface any `issueType` / `errorMessage` to the user
- Show success count and any failures
- For failures, offer to retry just the failed wallets

---

# EXCHANGE FLOW

---

## Step EX-1 — Introduction & Guide

Show the user the integration guide link:

> Before connecting an exchange, please review the **Tres Finance Exchange Integration Guide**:
> 👉 https://help.tres.finance/article/integrating-your-exchange-accounts-with-tres-finance

Then fetch the **live validated exchange list** from TRES MCP — never hardcode it:

```graphql
query GetAllValidatedExchanges {
  ledgerFilters {
    allValidatedExchanges {
      id
      displayName
    }
  }
}
```

This returns the authoritative list of supported exchanges (47 as of writing, but always fetch live). Sort A-Z by `displayName`. Present as a native `<select>` dropdown using `ask_user_input_v0` or inline in a `show_widget` form, mirroring the Tres UI with a "Connection Guidelines ↗" link alongside the label.
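
A short sketch of preparing the options, assuming `data` is the `data` object of the GraphQL response. The helper name and the case-insensitive ordering are assumptions.

```python
def exchange_options(data):
    """Hypothetical helper: (displayName, id) pairs sorted A-Z."""
    exchanges = (data.get("ledgerFilters") or {}).get("allValidatedExchanges") or []
    # Assumption: case-insensitive ordering reads more naturally in a picker.
    ordered = sorted(exchanges, key=lambda e: e["displayName"].casefold())
    return [(e["displayName"], e["id"]) for e in ordered]
```

An empty result should trigger the fallback listed under Error Messages & Recovery.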

---

## Step EX-2 — Fetch Required Fields for the Selected Exchange

Once the user selects an exchange, fetch its credential fields. **Use the `id` value (lowercase) as the `exchangeName`:**

```graphql
query ExchangeRequiredFields {
  exchangeRequiredFields {
    requiredFields(exchangeName: "<exchange_id_lowercase>") {
      name
      type
      description
      mapping
    }
  }
}
```

**Important:** Skip any field whose `mapping` starts with `https://`. These entries are integration guide links, not credential inputs; show each one as a clickable link instead.

Store the remaining fields. Each field has:
- `name` — the credential field key
- `description` — the human-readable label to show the user
- `mapping` — the key used when constructing `platformKeys` (e.g. `platform_keys.api_key`)
- `type` — use to determine input type
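
A minimal sketch of separating guide links from credential inputs, assuming `required_fields` is the `requiredFields` list from the query. The helper name is hypothetical.

```python
def split_required_fields(required_fields):
    """Hypothetical helper: return (credential fields, guide link URLs)."""
    credentials, links = [], []
    for item in required_fields:
        mapping = item.get("mapping") or ""
        if mapping.startswith("https://"):
            links.append(mapping)  # show as a link, never ask for a value
        else:
            credentials.append(item)
    return credentials, links
```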

---

## Step EX-3 — Collect Exchange Credentials (Conversational)

**Do NOT render an HTML widget.** Instead, ask the user for credentials in plain conversational steps.

First, show the integration guide link:
> 📖 Before connecting, review the guide: https://help.tres.finance/article/integrating-your-exchange-accounts-with-tres-finance

Then ask for the fields returned in Step EX-2, either one by one or all at once in a single prompt, clearly listing what is needed. For example:

```
To connect <Exchange Name>, I need the following:

**Account Name** (required) — a friendly name for this account in Tres
**API Key** (required)
**API Secret** (required, will be stored securely)
**Tags** (optional) — comma-separated tags

Please provide these values. Keep API secrets private — do not share them in public channels.
```

- For fields where `field.name` contains "secret", "private", "signing", or "passphrase" — note they will be stored securely
- For optional fields (e.g. OKX sub-account), label them clearly as `(optional)`
- Skip any field where `mapping` starts with `https://` — show it as a link instead
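
These labelling rules can be sketched as follows. The query does not return an optional/required flag, so the `optional_names` argument is an assumption; the helper name is hypothetical.

```python
SENSITIVE_WORDS = ("secret", "private", "signing", "passphrase")


def field_prompt_lines(fields, optional_names=()):
    """Hypothetical helper: one prompt line per credential field."""
    lines = []
    for item in fields:
        if (item.get("mapping") or "").startswith("https://"):
            continue  # guide links are shown separately
        # Assumption: the caller knows which fields are optional.
        notes = ["optional" if item["name"] in optional_names else "required"]
        if any(word in item["name"].lower() for word in SENSITIVE_WORDS):
            notes.append("will be stored securely")
        label = item.get("description") or item["name"]
        lines.append(f"**{label}** ({', '.join(notes)})")
    return lines
```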

### Mandatory confirmations (ask as yes/no questions before proceeding)
Before accepting the credentials, ask:
1. "Do you confirm the API key has **read-only permissions**? (yes/no)"
2. "Do you agree to the **Tres Finance Terms of Service**? (yes/no)"

Only proceed once both are confirmed.

Once all credentials and confirmations are collected, proceed to Step EX-4 to add the account to the queue.

---

## Step EX-4 — Accumulate Exchange Accounts

After collecting credentials for an exchange:
1. Parse and store the account data in a pending queue
2. Confirm: `✅ <accountName> (<exchange>) added to queue`
3. Display the running queue as a brief list:
   ```
   Queued accounts:
   1. My Binance Account (BINANCE_EXCHANGE)
   ```
4. Ask: "Would you like to **add another exchange** or **proceed to upload**?"

If the user wants to add another → loop back to **Step EX-1** (queued accounts are preserved).
If the user wants to proceed → go to **Step EX-5**.
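
One possible shape for a queue entry, as a sketch. The class, its fields, and the helper are hypothetical; the point is that credentials stay out of anything displayed back to the user.

```python
from dataclasses import dataclass, field


@dataclass
class QueuedAccount:
    """Hypothetical queue entry for one exchange account."""
    name: str
    platform: str
    credentials: dict = field(repr=False)  # excluded from repr so it is not echoed
    tags: list = field(default_factory=list)


def render_queue(queue):
    """Hypothetical helper: numbered list showing only name and platform."""
    lines = ["Queued accounts:"]
    lines += [f"{i}. {a.name} ({a.platform})" for i, a in enumerate(queue, start=1)]
    return "\n".join(lines)
```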

---

## Step EX-5 — Final Review & Confirmation

Present a plain-text summary of all queued accounts:

```
Ready to connect the following exchange accounts to Tres Finance:

1. My Binance Account (BINANCE_EXCHANGE)
2. Kraken Main (KRAKEN)

Shall I proceed?
```

Wait for explicit user confirmation ("yes", "confirm", "go ahead", etc.)

---

## Step EX-6 — Execute Exchange Account Creation

Call `updateBatchInternalAccounts` via TRES MCP for all queued accounts:

```graphql
mutation UpdateBatchInternalAccounts($internalAccounts: [InternalAccountInput]) {
  updateBatchInternalAccounts(internalAccounts: $internalAccounts) {
    internalAccounts {
      id
      name
      identifier
      parentPlatform
      status
    }
    validationResults {
      iaIdentifier
      validationResult {
        issueType
        errorMessage
      }
    }
  }
}
```

Variables per exchange account:
```json
{
  "name": "<accountName>",
  "identifier": "<accountName>",
  "parentPlatform": "<EXCHANGE_ID_UPPERCASE>",
  "tags": ["<tag1>"],
  "enforceCollectTransactions": true,
  "platformKeys": "{\"api_key\": \"...\", \"api_secret\": \"...\"}"
}
```

**Important:**
- `identifier` = account name (no blockchain address for exchanges)
- `platformKeys` = a **JSON string** (not an object), built from the `field.mapping` → value pairs collected in Step EX-3
- `parentPlatform` = exchange `id` uppercased (e.g. `binance_exchange` → `BINANCE_EXCHANGE`)
- Process all accounts in a single batch call where possible
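
A sketch of building one account entry. Stripping the `platform_keys.` prefix is an assumption inferred from the examples (mapping `platform_keys.api_key`, key `api_key`); verify it against the API. The helper name is hypothetical.

```python
import json

PREFIX = "platform_keys."


def build_exchange_input(account_name, exchange_id, values_by_mapping, tags=()):
    """Hypothetical helper: one InternalAccountInput entry for an exchange account."""
    # Assumption: keys inside platformKeys omit the "platform_keys." prefix.
    keys = {
        (m[len(PREFIX):] if m.startswith(PREFIX) else m): value
        for m, value in values_by_mapping.items()
    }
    return {
        "name": account_name,
        "identifier": account_name,  # exchanges have no blockchain address
        "parentPlatform": exchange_id.upper(),
        "tags": list(tags),
        "enforceCollectTransactions": True,
        "platformKeys": json.dumps(keys),  # a JSON string, not an object
    }
```

Using `json.dumps` instead of string concatenation keeps quotes and backslashes inside secrets correctly escaped.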

### Result handling
- Show success/failure per account
- Surface `issueType` and `errorMessage` for failures
- Offer to retry failed accounts

---

## Error Messages & Recovery

| Situation | What to do |
|-----------|-----------|
| CSV has no `address` column | Ask user to map which column contains the wallet address |
| Unknown network name | Fuzzy-match to the nearest `ParentPlatform` enum value, show a warning in the preview, ask user to confirm |
| Address format invalid | Mark as error in preview; user must fix or remove the row before upload |
| Duplicate in batch | Mark both rows as errors; user must remove or fix one |
| Wallet already exists in Tres | Mark as ⚠️ warning; proceed (the API will update it) |
| No file and no wallets typed | Prompt user to either upload a file or paste wallets in the manual entry format |
| Batch > 200 wallets | Skip existing-wallet API check; show informational note |
| MCP mutation returns error | Show error per wallet; offer retry |
| Exchange credentials rejected | Show the validation error and prompt user to re-enter credentials |
| `exchangeRequiredFields` returns empty | Inform user that this exchange may need manual setup; link to the guide |
| `allValidatedExchanges` returns empty | Fall back to informing user and linking to https://help.tres.finance |
